# Individual Contributor License Agreement ("Agreement") v2.2

Thank you for your interest in the Anthropic SDK for Rust project (the "Project"), owned and managed by Anthropic, PBC (the "Company"). To clarify the intellectual property license granted with Contributions from any person or entity, the Company must have on file a signed Contributor License Agreement ("CLA") from each Contributor, indicating agreement with the license terms below. This Agreement is for Your protection as a Contributor as well as the protection of the Company and its users. It does not change Your rights to use Your own Contributions for any other purpose.

You accept and agree to the following terms and conditions for Your Contributions (present and future) that You submit to the Company. In return, the Company shall not use Your Contributions in a way that is contrary to the public benefit or inconsistent with its bylaws in effect at the time of the Contribution. Except for the license granted herein to the Company and recipients of software distributed by the Company, You reserve all right, title, and interest in and to Your Contributions.

## 1. Definitions

"You" (or "Your") shall mean the copyright owner or legal entity authorized by the copyright owner that is making this Agreement with the Company. For legal entities, the entity making a Contribution and all other entities that control, are controlled by, or are under common control with that entity are considered to be a single Contributor. For the purposes of this definition, "control" means (i) the power, direct or indirect, to cause the direction or management of such entity, whether by contract or otherwise, or (ii) ownership of fifty percent (50%) or more of the outstanding shares, or (iii) beneficial ownership of such entity.

"Contribution" shall mean any original work of authorship, including any modifications or additions to an existing work, that is intentionally submitted by You to the Company for inclusion in, or documentation of, any of the products owned or managed by the Company (the "Work"). For the purposes of this definition, "submitted" means any form of electronic, verbal, or written communication sent to the Company or its representatives, including but not limited to communication on electronic mailing lists, source code control systems, and issue tracking systems that are managed by, or on behalf of, the Company for the purpose of discussing and improving the Work, but excluding communication that is conspicuously marked or otherwise designated in writing by You as "Not a Contribution."

## 2. Grant of Copyright License

Subject to the terms and conditions of this Agreement, You hereby grant to the Company and to recipients of software distributed by the Company a perpetual, worldwide, non-exclusive, no-charge, royalty-free, irrevocable copyright license to reproduce, prepare derivative works of, publicly display, publicly perform, sublicense, and distribute Your Contributions and such derivative works.

## 3. Grant of Patent License

Subject to the terms and conditions of this Agreement, You hereby grant to the Company and to recipients of software distributed by the Company a perpetual, worldwide, non-exclusive, no-charge, royalty-free, irrevocable (except as stated in this section) patent license to make, have made, use, offer to sell, sell, import, and otherwise transfer the Work, where such license applies only to those patent claims licensable by You that are necessarily infringed by Your Contribution(s) alone or by combination of Your Contribution(s) with the Work to which such Contribution(s) was submitted. If any entity institutes patent litigation against You or any other entity (including a cross-claim or counterclaim in a lawsuit) alleging that Your Contribution, or the Work to which You have contributed, constitutes direct or contributory patent infringement, then any patent licenses granted to that entity under this Agreement for that Contribution or Work shall terminate as of the date such litigation is filed.

## 4. Legal Entitlement

You represent that You are legally entitled to grant the above license. If Your employer(s) has rights to intellectual property that You create that includes Your Contributions, You represent that You have received permission to make Contributions on behalf of that employer, that Your employer has waived such rights for Your Contributions to the Company, or that Your employer has executed a separate Corporate CLA with the Company.

## 5. Original Creation

You represent that each of Your Contributions is Your original creation (see section 7 for submissions on behalf of others). You represent that Your Contribution submissions include complete details of any third-party license or other restriction (including, but not limited to, related patents and trademarks) of which you are personally aware and which are associated with any part of Your Contributions.

## 6. Support and Warranties

You are not expected to provide support for Your Contributions, except to the extent You desire to provide support. You may provide support for free, for a fee, or not at all. Unless required by applicable law or agreed to in writing, You provide Your Contributions on an "AS IS" BASIS, WITHOUT WARRANTIES OR CONDITIONS OF ANY KIND, either express or implied, including, without limitation, any warranties or conditions of TITLE, NON-INFRINGEMENT, MERCHANTABILITY, or FITNESS FOR A PARTICULAR PURPOSE.

## 7. Third-Party Work

Should You wish to submit work that is not Your original creation, You may submit it to the Company separately from any Contribution, identifying the complete details of its source and of any license or other restriction (including, but not limited to, related patents, trademarks, and license agreements) of which You are personally aware, and conspicuously marking the work as "Submitted on behalf of a third-party: [named here]".

## 8. Notification

You agree to notify the Company of any facts or circumstances of which You become aware that would make these representations inaccurate in any respect.
