# Working in this repository

Context for contributors (human or AI) on how this repository is put together, plus the things reviews most often come back to.

## This repository's own rules

The generator writes the rest of this file. Rules about this repository's hand-written code go in this section, and a change anywhere else in the file belongs in the generator.

### Overview

- These rules cover all hand-written parts of the crate.
- The crate is Anthropic's client library for the Claude API. Programs import it as `anthropic`.
- The hand-written parts are `src/helpers/`, `src/platforms/`, `src/credentials/` (except `cache`), the `custom` modules of `src/dispatch`, `src/error` and `src/telemetry`, `src/lib.md`, `examples/` and `README.md`. A helper adds methods to a generated type from its own file, in an `impl` block.
- A file's path is its module's path, except for the stream types in `src/helpers/messages` and their beta aliases in `src/helpers/streams.rs`, which are public in `streaming`. Helpers for what is in beta are under `helpers::beta`. A beta helper with a stable twin has the twin's name with `Beta` added, as `BetaMessageStream` does. Code that several helpers share is in `src/helpers/internal/`.
- Each cloud platform is a module under `platforms` with its own `Client`, behind a Cargo feature. A maintainer lists the methods that the platform supports in the generator's config. Features are additive, and the docs show the feature that each item needs.
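A minimal sketch of how a helper can add a method to a generated type without touching the generated file. The two inline modules stand in for two files, and `Note` and `joined_text` are hypothetical names, not items of this crate.

```rust
// Stands in for a generated file. `Note` is a hypothetical type.
pub mod types {
    pub struct Note {
        pub parts: Vec<String>,
    }
}

// Stands in for a hand-written helper file.
mod helpers {
    use super::types::Note;

    // An inherent `impl` may live in any module of the crate that defines the type.
    impl Note {
        /// Returns the parts concatenated into one string (hypothetical helper).
        pub fn joined_text(&self) -> String {
            self.parts.concat()
        }
    }
}
```

Callers see `joined_text` as an ordinary method of the type, even though the module that defines it is private.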

### Layout and formatting

- A module that has a folder is `foo/mod.rs`, never `foo.rs` beside `foo/`.
- Imports from one crate are one `use` statement (rustfmt's `imports_granularity = "Crate"`).
- The contents of `json!` are formatted as JSON: `{ "a": 1 }` on one line if it fits, otherwise one key or item per line.
- Don't use `#[path]`. An `allow(dead_code)` has a reason that says when it can be removed.
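The import and `dead_code` rules might look like this in a small file. Both functions are hypothetical and exist only for illustration.

```rust
// Everything from `std` comes in through one `use` statement.
use std::{collections::BTreeMap, fmt::Write};

/// Renders headers as `name: value` lines (hypothetical function).
pub fn render_headers(headers: &BTreeMap<String, String>) -> String {
    let mut out = String::new();
    for (name, value) in headers {
        // Writing to a `String` cannot fail, so the result is ignored.
        let _ = writeln!(out, "{name}: {value}");
    }
    out
}

// Remove this `allow` once the first caller lands (hypothetical function and reason).
#[allow(dead_code)]
fn header_count(headers: &BTreeMap<String, String>) -> usize {
    headers.len()
}
```

From Rust 1.81, the reason can also go in the attribute itself, as `#[allow(dead_code, reason = "…")]`.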

### Names and shapes

- A value is built with `new(required…)` and setters named after the field. `tools([…])` replaces a list, and `add_tool(…)` appends to it.
- Streams, including `auto_pager()` and `pages()`, are read with `try_next().await?`, and also implement `Stream`. Dropping one cancels it.
- A helper that sends one request returns a `Call`.
- A trait that callers implement has methods that return `impl Future + Send`, so that callers can write `async fn`. A method's inputs come in one request or context value, which can gain fields. A trait that only this crate implements is sealed.
- What cannot be right does not compile. A setter is on the struct of a variant, never on the enum, and a state that callers can see is a type or an enum, never a private flag.
- Don't add a helper for what Rust can already say. A variant of a union has no `as_x()` or `is_x()` (callers `match`), and `From`, `TryFrom` or `Into` comes before a name of our own.
- `TryFrom` checks its input, and `from_raw` is the visible way to skip the check. `From` cannot fail and loses nothing, unless its docs list what it drops. A stable request type and its beta copy have no public conversion.
- A helper does not clean up, guess or repair, unless its docs say so: a reply goes back into a request as it came, and one that does not fit its type is an error.
- The caller asks for a cost at the call site, as with `accumulate()`. Anything that clones or buffers says so in its docs.
- Leave room for the next option. A positional argument is something the call can't do without; a timeout, a limit or a switch is a setter on a builder or on the future. What a caller implements or passes (a trait method, a closure) takes one request or context type of ours that can grow, and returns a type of ours where the answer may grow. No tuples for values that may gain a part, and a `bool` only as the one argument of a setter named after it.
- Stable and beta share one generic type, whose type parameter never has to be written. What cannot be generic is written out twice, a long beta copy in a `beta.rs` beside it. New code does not use a macro for this, and has no `macro_rules!` where plain code will do, because users read it.
- Time comes from `crate::time`, which also works on wasm. Waits come from the client's `AsyncSleep`.
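A minimal sketch of the builder rules: `new` takes what is required, `tools` replaces the list, `add_tool` appends to it, and a setter that only one variant can use sits on that variant's struct. `RunParams`, `Output` and `FileOutput` are hypothetical types, and tools are plain strings to keep the sketch short.

```rust
/// Hypothetical params type with one required value.
#[derive(Debug, Clone, PartialEq)]
pub struct RunParams {
    model: String,
    tools: Vec<String>,
    output: Output,
}

impl RunParams {
    pub fn new(model: impl Into<String>) -> Self {
        Self { model: model.into(), tools: Vec::new(), output: Output::Text }
    }

    /// Replaces the whole list.
    pub fn tools(mut self, tools: impl IntoIterator<Item = impl Into<String>>) -> Self {
        self.tools = tools.into_iter().map(Into::into).collect();
        self
    }

    /// Appends one item to the list.
    pub fn add_tool(mut self, tool: impl Into<String>) -> Self {
        self.tools.push(tool.into());
        self
    }

    pub fn output(mut self, output: impl Into<Output>) -> Self {
        self.output = output.into();
        self
    }
}

/// Hypothetical union. It has no setters of its own.
#[derive(Debug, Clone, PartialEq)]
#[non_exhaustive]
pub enum Output {
    Text,
    File(FileOutput),
}

/// Hypothetical struct of the `File` variant.
#[derive(Debug, Clone, PartialEq)]
pub struct FileOutput {
    path: String,
    overwrite: bool,
}

impl FileOutput {
    pub fn new(path: impl Into<String>) -> Self {
        Self { path: path.into(), overwrite: false }
    }

    /// A `bool` as the one argument of a setter named after it.
    pub fn overwrite(mut self, overwrite: bool) -> Self {
        self.overwrite = overwrite;
        self
    }
}

impl From<FileOutput> for Output {
    fn from(file: FileOutput) -> Self {
        Output::File(file)
    }
}
```

Because `overwrite` exists only on `FileOutput`, calling it on `Output::Text` does not compile.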

### Errors

- A function returns the narrowest error that it can fail with, without variants that it cannot return: `CallError` if it sends a request, `StreamError` or `BodyError` if it reads a response, `ParseJsonError` if it only parses. All convert into `anthropic::Error`.
- A separate family of failures is an enum that derives `thiserror::Error`, or an opaque `…Error` with `kind()`. It converts into `Error`, as `Other` unless a variant fits.
- A log event names one of the targets in `src/lib.md`. A duration is a number in a field that ends in `_ms`.
- An error message may include its cause. `source()` then skips what the message repeats (`error::source_after`), and `Error::downcast_ref` still finds the cause.
- An error event in a stream is an `ErrorEvent`. It has no `status()`, but its `kind()` follows the event's code or type. This takes the place of the shared rule that such an event never gets the class for a status.
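A minimal sketch of an opaque error with `kind()` that converts into a wider error as `Other`. `ProfileError`, `find_profile` and `run` are hypothetical, and `SdkError` is a simplified stand-in for `anthropic::Error`, not its real definition.

```rust
use std::{error::Error as StdError, fmt};

/// Hypothetical kinds for one family of failures.
#[derive(Debug, Clone, Copy, PartialEq, Eq)]
#[non_exhaustive]
pub enum ProfileErrorKind {
    NotFound,
}

/// Hypothetical opaque error: private fields, read through `kind()`.
#[derive(Debug)]
pub struct ProfileError {
    kind: ProfileErrorKind,
    name: String,
}

impl ProfileError {
    pub fn kind(&self) -> ProfileErrorKind {
        self.kind
    }
}

impl fmt::Display for ProfileError {
    fn fmt(&self, f: &mut fmt::Formatter<'_>) -> fmt::Result {
        match self.kind {
            ProfileErrorKind::NotFound => write!(f, "profile `{}` was not found", self.name),
        }
    }
}

impl StdError for ProfileError {}

/// Simplified stand-in for the crate-wide error (assumption).
#[derive(Debug)]
#[non_exhaustive]
pub enum SdkError {
    Other(Box<dyn StdError + Send + Sync>),
}

impl From<ProfileError> for SdkError {
    fn from(error: ProfileError) -> Self {
        SdkError::Other(Box::new(error))
    }
}

/// Returns the narrowest error. Only "default" exists in this sketch.
pub fn find_profile(name: &str) -> Result<(), ProfileError> {
    if name == "default" {
        return Ok(());
    }
    Err(ProfileError { kind: ProfileErrorKind::NotFound, name: name.to_string() })
}

/// `?` widens the narrow error through the `From` impl.
pub fn run(name: &str) -> Result<(), SdkError> {
    find_profile(name)?;
    Ok(())
}
```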

### Docs and examples

- The repository has no guides. How to use the SDK is on its page of the docs site, and what a caller must know about an item is in the item's docs, in a line or two. Every code block compiles, and wrapper code goes in hidden lines.
- Docs, comments and messages are written for two readers: an SDK engineer who knows little Rust, and a Rust engineer who is new to this API. Use full sentences and the standard technical terms (returns, deserialize, symlink, localhost, cancel safe), as the docs of tokio or reqwest do.
- Each public item's docs stand alone, because an editor's hover shows nothing else. Name or link a product term on first use ("message batch", not "the batch"). Repeat a noun where a pronoun could mean two things. Give each case its own sentence, list three or more conditions as bullets, and say what follows from a rule: what fails, and what to do instead.
- One word for one thing: a *response* answers an HTTP request, and a *reply* is the model's message. A *call* covers all its *attempts*. A field is *missing* or *has the wrong type*. The API *rejects* a request, and a *refusal* comes from the model. Write *directory*, *symlink*, *platform*, *supports* and *queued*.
- Examples are few and short, about one for each helper. An example opens with one `//!` sentence and the command that runs it, and has an entry in `Cargo.toml`.
- A new Cargo feature gets a row in `src/lib.md`.

### Tests

- Hand-written tests are one binary, `tests/helpers.rs`, with a folder for each subject. A test gets a file of its own only if it sets process-wide state. Shared fakes and fixtures are in `tests/common`.
- A tripwire is a test that fails, never a build of the library that fails. Code treats a generated variant, field or enum value that it doesn't name like an unknown one (`_`, `..`). `src/helpers/tripwires/mod.rs` checks the lists, and a list that is private to its module is checked by a test named `tripwire_…` beside it.
- A tripwire that a change of the API can set off is marked `#[ignore]`, so that it doesn't fail a pull request or a branch with an early version of the API. Its name or module contains `tripwire`. `./scripts/tripwires` runs these, and CI runs it on `synced/published` only, so run it yourself when you change a list.
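A tripwire for a private list could be shaped like the sketch below. The field names and `copy_fields` are hypothetical, and `GENERATED_FIELDS` stands in for however the test reads the names off the generated type.

```rust
// Assumption: stands in for names read from the generated type.
const GENERATED_FIELDS: &[&str] = &["id", "role", "text"];
// The hand-written list that a hypothetical `copy_fields` relies on.
const COPIED_FIELDS: &[&str] = &["id", "role", "text"];

/// Returns the names in `left` that `right` does not contain.
fn difference<'a>(left: &[&'a str], right: &[&'a str]) -> Vec<&'a str> {
    left.iter().copied().filter(|name| !right.contains(name)).collect()
}

// Ignored by default, because a change of the API can set it off.
#[test]
#[ignore]
fn tripwire_copied_fields() {
    let added = difference(GENERATED_FIELDS, COPIED_FIELDS);
    let removed = difference(COPIED_FIELDS, GENERATED_FIELDS);
    assert!(
        added.is_empty() && removed.is_empty(),
        "update `copy_fields`: added {added:?}, removed {removed:?}"
    );
}
```

The library still builds when the lists drift apart. Only the test fails, and its message names the code to update.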

### What a release may change

- The crate follows SemVer as Cargo defines it. New fields, variants and methods are not breaking. Beta items, defaults, retry rules and the minimum Rust version may change in a minor release, and the changelog says so.
- The public API exposes types from `http`, `http-body`, `bytes`, `serde`, `serde_json` and `futures-core`. A type from any other crate appears only behind a Cargo feature.
- In this repository, `detect-breaking-changes` compiles a use of every public item of the base, including hand-written ones. It misses changes in what a function does, such as changed defaults and newly rejected inputs. Call those out yourself.
- A value, variant or error code that gains a name silently stops matching `Unknown` or `Other`, so nothing may be readable only through that arm. New information about an error is a new method, or a new field of its variant; an existing kind or variant is never split.
- A trait that callers implement gains only methods with a default body that is safe to fall back on, since existing wrappers do not forward them. A new transport capability goes through `send`.
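A minimal sketch of why a new trait method needs a safe default: a wrapper written before the method existed falls back on the default rather than on the inner value. All names are hypothetical, and the methods are synchronous only to keep the sketch short.

```rust
/// Hypothetical context value that can gain fields.
#[derive(Debug, Default)]
#[non_exhaustive]
pub struct Context {}

#[derive(Debug, PartialEq)]
#[non_exhaustive]
pub enum CachePolicy {
    Never,
    Reuse,
}

/// Hypothetical trait that callers implement.
pub trait TokenSource {
    fn token(&self, context: &Context) -> String;

    /// Added later. Never caching is the answer that is safe to fall back on.
    fn cache_policy(&self, _context: &Context) -> CachePolicy {
        CachePolicy::Never
    }
}

pub struct Fixed;

impl TokenSource for Fixed {
    fn token(&self, _context: &Context) -> String {
        "fake-token".to_string()
    }

    fn cache_policy(&self, _context: &Context) -> CachePolicy {
        CachePolicy::Reuse
    }
}

/// An existing wrapper that forwards only the method it knew about.
pub struct Wrapper<T>(pub T);

impl<T: TokenSource> TokenSource for Wrapper<T> {
    fn token(&self, context: &Context) -> String {
        self.0.token(context)
    }
}
```

`Wrapper(Fixed)` reports `CachePolicy::Never` although `Fixed` reports `Reuse`, so the wrapper loses an optimization but stays correct.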

## Rules every generated repository shares

These rules don't depend on the language. The SDKs for this API in other languages carry the same text.

### Generated and hand-written code

- Most of this repository is generated from the OpenAPI spec, and hand-written code sits on top. Generated files carry no marker comment, and hand-written methods, imports, and whole blocks sit inside many of them. So a file's location doesn't tell you who owns a given line.
- Check whether a line is generated before you change it. A commit the generator produced carries a `Stainless-Generated-From: <sha>` trailer, and a hand-written commit has none. The SHA is the generator's own output for that commit, with no hand-written code in it. Find the latest one with `git log -1 --grep='^Stainless-Generated-From: ' --format='%(trailers:key=Stainless-Generated-From,valueonly)'`, fetch it with `git fetch origin <sha>`, and diff a file against it with `git diff <sha> -- <path>`. Lines that appear only on your side are hand-written. If the line you want to change is in the generated commit, the fix probably belongs in the generator.
- New generator output is merged with hand edits, so an edit to a generated file survives regeneration but can conflict with it. What matters is where the lines go, not how many there are. Changing lines the generator writes, such as a method's parameters or how it builds the request, is likely to conflict the next time the spec changes. Adding lines of your own, such as a new file, a new method, or a block in a method body, is usually fine, even a large one.
- When you resolve a conflict with a codegen push, don't bring back code the generator removed.
- Fix generator-owned behavior in the generator or the spec. If a local patch has to land first, say in the PR that the real fix is upstream. A real response the generated types can't represent (a missing field, an unknown enum member, a nullability mismatch) is a spec bug. Broken generated plumbing (request building, retries, SSE decoding, serialization) is a generator bug.
- The generator also writes `REVIEW.md`, and all of this file except "This repository's own rules".
- The generator writes workflows under `.github/workflows` as well. Avoid editing one, because a change tends to conflict with the next codegen push.
- Don't add a comment that marks code as hand-written or as generated. Remove one from a block you are already editing.
- Don't commit `.stats.yml`, `scripts/mock-spec.json.gz`, or any other file only the generator writes. They conflict with the next codegen push.

### Branches

- PRs target the repository's default branch. In the public repository that is `main`. Elsewhere, don't assume its name (`gh repo view --json defaultBranchRef` shows it).
- Rebase onto the current base before you ask for review. A stale base shows up as unrelated changed files.

### Running the checks

- `./scripts/lint` and `./scripts/test` are what CI runs, so run them before you push.
- It is fine to call the tools behind `./scripts/lint` and `./scripts/test` directly for a quick, targeted check while you work.
- Where `./scripts/mock` exists, `./scripts/test` starts a mock API server on port 4010, unless one is already up or `TEST_API_BASE_URL` is set. The mock server needs Node.
- `./scripts/mock` runs the mock server on its own. It serves `scripts/mock-spec.json.gz` unless you pass a spec path or URL, and `--daemon` runs it in the background.
- Nothing in a default run calls a real endpoint. A test that does is skipped unless an environment variable turns it on.
- Rarely silence a checker. A suppression usually means the code is doing something wrong, so fix the code or its types first. One that stays names its rule and has an obvious reason.

### Design

- Ask how the repository already does it. A new sibling follows the shape of the existing ones. Extend a shared helper rather than writing a copy in a feature's folder.
- Inline a helper that has one caller. When you extract a helper, move every existing caller to it in the same PR.
- Prefer generated types to hand-written copies. Where this language generates constants, use them instead of string literals.
- Prefer code that passes through what it doesn't handle, so that it needs no complete list of generated fields, variants, or names. A list needs a tripwire test (see Tests) only where a missed member would cause a bug, such as a new field dropped quietly.
- Add a cache only for a cost you have measured, and give the number in the PR.
- Type safety comes first. Going around the type system is occasionally necessary, but it is usually a sign that something should be restructured.
- Name things for what they mean, not how they are built.
- Order a file by importance. What a reader came for goes at the top, and small internal helpers go at the bottom.

### Comments and docs

- Write no comment by default. When one is needed, keep it to a line or two that states a non-obvious why. Prefer a clearer name to a comment.
- Never restate the code, narrate its history, record tracked work, or note what another SDK does.
- Public API gets a doc comment. Update it, and any Markdown guide that covers the feature, when the behavior changes.
- Don't add documentation to `README.md`, or links to individual docs pages or to Markdown guides in the repository. Its only documentation link is the one to the docs site, and documentation goes there.
- Check a claim such as "the API rejects X" against the official API docs before you write it in a comment, an error message, or a PR. A third-party page or a bug report isn't a source.

### Tests

- A behavior change comes with a test that fails before it and passes after. Test both sides of a guard, and check that the setup really reaches the path in the test's name.
- Test behavior through the public API with HTTP mocked. For code that shapes a request, assert on the wire request: method, path, headers, and body.
- The generated tests for API methods only check shapes against the mock server. A behavior test for hand-written code goes in a hand-written file.
- Cover every copy of logic that exists more than once.
- Build fixtures from what the server sends. Keep keys and IDs in them obviously fake.
- In a stream fixture, leave out a key the server omits rather than setting it to `null`.
- Cases that differ only in input share one parameterized test.
- A test that changes an environment variable or other process state puts it back.
- A tripwire test asserts no behavior. It compares a hand-written list with the generated type the list was derived from, and fails when the spec changes one without the other. Its failure message or comment names the hand-written code to update.
- The compiler or type checker can be the tripwire. A list that it already checks against the generated type needs no test.
- Tripwires are a stopgap. The goal is for the generator to emit anything that depends on generated output, and each tripwire goes away once it does.
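In Rust, one way to parameterize a test is a loop over a table of cases. This sketch covers both sides of a guard, including the boundary. `fits_upload_cap` and the cap of 100 are hypothetical.

```rust
/// Hypothetical guard on the size of a local file.
pub fn fits_upload_cap(len: u64, cap: u64) -> bool {
    len <= cap
}

#[test]
fn upload_cap_accepts_up_to_the_cap() {
    // Each case is (length, expected result) for an assumed cap of 100.
    let cases = [(0, true), (100, true), (101, false)];
    for (len, expected) in cases {
        // The message names the case that failed.
        assert_eq!(fits_upload_cap(len, 100), expected, "len = {len}");
    }
}
```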

### Commits and pull requests

- Commit subjects and PR titles follow Conventional Commits (`feat(scope):`, `fix(scope):`, `chore`, `docs`). A `!` or a `BREAKING CHANGE:` footer marks the release as breaking (a major version, or a minor one below 1.0). Only a maintainer adds one.
- If `.version-manifest.json` exists, every PR adds a changelog entry or carries the `skip-changelog` label, and CI fails it otherwise. An entry is a new file in `.changelog/`, the directory beside `CHANGELOG.md`, under any name such as `close-socket.md`.
- An entry's first line is a Conventional Commits subject such as `fix(client): close the socket on timeout`. What users need beyond that, such as migration notes, goes in a body: a blank line, then any Markdown. A footer in the body has no effect, so only a `!` marks an entry as breaking.
- Release automation moves the entry into `CHANGELOG.md` when it sets the version, with the body under the subject's line, so don't edit `CHANGELOG.md` by hand.
- If `.version-manifest.json` doesn't exist, release automation writes `CHANGELOG.md` and the version files from the commit subjects, and a manual edit is overwritten or conflicts with the release PR.
- Either way, release automation writes the version, so don't edit it by hand. Where PRs add entries, a maintainer sets the version of the next release by adding the file `.changelog/version`. It holds one line, a version higher than the current one, such as `2.0.0`. A PR that adds only that file needs no entry.
- Where PRs add entries and `.version-manifest.json` lists several packages, each package has its own `CHANGELOG.md` and `.changelog/`, and a PR adds an entry to every package it changes. A release leaves out a package whose `.changelog/` holds no file, so a change merged with `skip-changelog` ships only once another change has added an entry for that package.
- An entry's type is one of `feat`, `fix`, `perf`, `revert`, `chore`, `docs`, `style`, `refactor` and `build`. `test` and `ci` are hidden commit types, so CI fails a PR whose entry has one, with or without a `!`. Where release automation writes `CHANGELOG.md` from commit subjects, `release-please-config.json` lists the commit types, and a subject with no type doesn't reach the changelog.
- A change users will notice gets a changelog note, even when it fixes a bug, so don't give it a hidden commit type. Rejecting input that used to be accepted is one such change, and so is a different error type.
- Make one logical change per PR. Unrelated fixes, formatting churn, and incidental lockfile changes go elsewhere. Split a large feature into stacked PRs.
- When you replace a PR, close the old one with a link to the new one.
- Port a behavior change to the other SDKs and link the sibling PRs, or say why it is specific to this language.
- A PR description says what was wrong, with a short before and after, what changed, and how you know it works.
- The description lists every new public name, parameter, and option. It calls out behavior changes, wire-level changes, breaks in hand-written API, divergence from the other SDKs, and anything you could not verify.
- Update the description when a later commit changes the scope.

## Rules every client library shares

These rules are about the design of a client library. They don't depend on the language either. A helper, below, is hand-written public code built on the generated client.

### Public API and compatibility

- Anything a user can reach without going through a private or internal name is public, documented or not. So new things start private, and are made public on purpose.
- Don't make something public unless users need it. Every public name has to be supported from then on. A helper, constant, or option stays private when only the SDK uses it, even if exposing it would be convenient.
- Runtime behavior is the contract. A runtime change users could depend on is breaking even when no signature changes, and no check sees it.
- With a new feature switched off, nothing changes: the requests, the responses, and the errors are the same as before the feature existed.
- New implicit behavior ships with a way to turn it off.
- A rename or removal keeps the old name as a deprecated alias. A behavior change users could depend on waits for a deprecation cycle or the next breaking release (a major version, or a minor one below 1.0).
- Retiring an option before a breaking release means keeping it working, marking it deprecated the way this language does, and removing it at the next breaking release. Passing the option fails only if the old behavior can't be honored at all.
- A deprecation names the replacement.
- Don't ship a deprecated alias for something that was never released. Rename it.
- A breaking release is rare and a maintainer's call. A small, technically breaking change doesn't warrant one. Describe the compatibility impact in the PR instead of asking for one.
- Where CI runs `detect-breaking-changes`, it checks the generated tests from a base against your branch. The base is the `breaking-change-baseline` tag when the repository has one, otherwise `main`. Where the repository also keeps a separate branch for the next release, a branch with commits of its own uses the commit where it left that branch instead, so a break that is already there doesn't fail it. If one of the branch's own commits has a `breaking-change-baseline-<name>` tag, that commit is the base. With neither a tag nor `main`, the job skips.
- Where CI runs `detect-breaking-changes`, it misses most breaks in hand-written API, and all changed defaults and newly rejected inputs. Call those out yourself.
- If your PR targets a branch other than the one for the next release and `detect-breaking-changes` fails the same way there, the break comes from that branch.
- Avoid a new runtime dependency unless it's absolutely necessary. An optional integration doesn't add its dependency for users who don't use it.
- Where an optional dependency can be missing at runtime, the code that needs it fails with an error that names the package to install.
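A minimal sketch of a rename that keeps the old name as a deprecated alias and names the replacement. `Options`, `retries` and `max_retries` are hypothetical names.

```rust
/// Hypothetical options type.
#[derive(Debug, Default, PartialEq)]
pub struct Options {
    max_retries: u32,
}

impl Options {
    /// The new name holds the logic.
    pub fn max_retries(mut self, max_retries: u32) -> Self {
        self.max_retries = max_retries;
        self
    }

    /// The old name forwards to the new one, so both behave the same.
    #[deprecated(note = "use `max_retries`")]
    pub fn retries(self, retries: u32) -> Self {
        self.max_retries(retries)
    }
}
```

Existing callers get a compiler warning with the note, and their code keeps working until the next breaking release.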

### Options

- There is one way to do each thing. Don't add a second option or function that does what an existing one already does.
- An option name can't change after release, so get it reviewed before the helper ships.
- If two settings can contradict each other, look for one setting with more values that removes that state.
- An on/off option accepts both values, so that a caller can turn a client-level setting off for one request.
- The environment never overrides a value the caller set on purpose, unless the caller asks it to.
- The doc comment of an option that has a default says what the default is.
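The option rules might be sketched as follows. An enum replaces two switches that could contradict each other, and `Option<bool>` keeps "off" apart from "not set". `LogBodies`, `CompressSetting` and the default of `false` are assumptions for illustration.

```rust
/// Hypothetical: one setting instead of separate "log" and "redact" switches,
/// so "redact without logging" cannot be expressed.
#[derive(Debug, Clone, Copy, Default, PartialEq)]
#[non_exhaustive]
pub enum LogBodies {
    #[default]
    Off,
    Redacted,
    Full,
}

/// Hypothetical on/off option as each source provides it. `None` means not set.
#[derive(Debug, Clone, Copy, Default)]
pub struct CompressSetting {
    pub request: Option<bool>,
    pub client: Option<bool>,
    pub env: Option<bool>,
}

impl CompressSetting {
    /// The request wins over the client, and both win over the environment.
    /// The default is `false` (assumption).
    pub fn resolve(self) -> bool {
        self.request.or(self.client).or(self.env).unwrap_or(false)
    }
}
```

With `request: Some(false)`, a single request turns the option off even when the client and the environment turn it on.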

### Requests and responses

- Send what the caller passed. Don't hoist, merge, reorder, default, or drop parts of a request the caller built.
- Let the API validate. It rejects media types, lengths, and formats it doesn't support, and the caller gets an actionable error. A client-side check is for something the API never sees, such as the size of a local file. If the client needs a cap for its own safety, make the cap configurable.
- Parse, don't validate. Leave type checking to the language's type checker, and don't reject a response the SDK could hand to the user. Check a value's type at runtime only where the code can't go on without knowing it, such as an error code that must be a string to dispatch on. Otherwise pass the value along as-is, whether it came from the API, including a model's tool input, or from a caller whose types cover it, even in a language that doesn't enforce types. A clearer error for a value that would fail anyway isn't a reason.
- Before you add a runtime type check, such as `typeof`, `isinstance`, `is_a?`, `respond_to?`, `instanceof`, `is_string`, or a helper that takes an untyped value and narrows it, find what real input reaches it and whether the rest of the SDK checks the same value, and name both in the PR description. Being more idiomatic or more robust isn't a reason, and neither is a review bot's finding.
- The two rules above have four exceptions: a `null` check on an optional value; a value that decides a security or permission question; a tool runner parsing a model's tool input into the tool's declared type; and a read into an error body that may not be an object, where that read would otherwise throw. In the last case, the fields that are read still pass through as-is.
- Never fail on data this version doesn't recognize. The API adds enum members, union variants, and fields, and a new one has to flow through the user's process. Handle the cases you know and pass the rest through untouched, above all in streaming and middleware code, where a failure tears down the caller's response.
- A permission or security decision is the exception. It treats an unrecognized value as a denial.
- When API output goes into a new request, carry the raw data across. Rebuilding it from typed properties drops whatever this version doesn't model.
- Don't send `null` for a value you mean to omit. Leave the key out, because the API can treat the two differently.
- An empty list is a real value. Don't treat it as absent.
- A helper never changes a list or map the caller passed. Copy it first.
- A header that holds a list is appended to and de-duplicated, not overwritten.
- A header that holds one value is replaced, not appended to, so that it is never sent twice.
- A retry loop in a helper follows the client's rules: 408, 409, 429, and 5xx are retryable, delays have jitter, and delays are capped.
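A minimal sketch of the retry rule. The status codes come from the list above. The exponential backoff, the 500 ms base, the 8 s cap and the 25% jitter are this sketch's own sample values.

```rust
use std::time::Duration;

// Sample values for this sketch.
const BASE: Duration = Duration::from_millis(500);
const CAP: Duration = Duration::from_secs(8);

/// Returns whether a response with this status may be retried.
pub fn is_retryable(status: u16) -> bool {
    matches!(status, 408 | 409 | 429 | 500..=599)
}

/// Returns the delay before a retry. `attempt` starts at 0, and `random` is a
/// number from 0.0 to 1.0 that the caller draws.
pub fn retry_delay(attempt: u32, random: f64) -> Duration {
    // Saturating arithmetic keeps a large `attempt` from overflowing.
    let backoff = BASE.saturating_mul(2u32.saturating_pow(attempt));
    // Jitter only shortens the delay, so the result never exceeds the cap.
    backoff.min(CAP).mul_f64(1.0 - 0.25 * random.clamp(0.0, 1.0))
}
```

Taking the random number as an argument keeps the function deterministic in tests.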

### Errors

- A failure a caller may want to handle separately has a type or value they can match on, following this SDK's existing error design.
- Reuse the existing error types before you add one. A family of related failures can have its own type.
- Generated code maps a response to an error, by its HTTP status and, where the spec declares error codes, by its code. A code this version doesn't know gets the error for its status. Leave that mapping to it.
- The error for a status or a code is generated from the spec, so don't hand-write one. A new one is a spec change.
- Keep the original error as the cause.
- Error text is actionable. It names the option, where its value came from, and the fix. Each failed check has its own message, with the actual value in it unless that value is a secret.
- Two options that conflict are an error, not a warning. Rejecting an option the SDK used to ignore is a breaking change, so deprecate it first.
- Never tell failures apart by matching the text of an error. That text changes without notice.
- Keep secrets out of errors, logs, and debug output.
- Library code never prints to stdout.
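A minimal sketch of an actionable error: it names the option, where the value came from, the value and the fix, and it keeps the original error as the cause. `InvalidRetries`, `parse_retries` and the option name are hypothetical.

```rust
use std::{error::Error, fmt, num::ParseIntError};

/// Hypothetical error for one failed check.
#[derive(Debug)]
pub struct InvalidRetries {
    origin: String,
    value: String,
    cause: ParseIntError,
}

impl fmt::Display for InvalidRetries {
    fn fmt(&self, f: &mut fmt::Formatter<'_>) -> fmt::Result {
        // The value is shown because it is not a secret.
        write!(
            f,
            "`max_retries` from {} is {:?}: set it to a whole number such as 2",
            self.origin, self.value
        )
    }
}

impl Error for InvalidRetries {
    fn source(&self) -> Option<&(dyn Error + 'static)> {
        Some(&self.cause)
    }
}

/// Parses the option, recording where the value came from (hypothetical).
pub fn parse_retries(origin: &str, value: &str) -> Result<u32, InvalidRetries> {
    value.parse().map_err(|cause| InvalidRetries {
        origin: origin.to_string(),
        value: value.to_string(),
        cause,
    })
}
```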

### Library design

- Much of the hand-written logic exists more than once, for example once for each way to send the same request. A fix to one copy goes to the others in the same PR. Sharing the logic through an internal helper beats keeping copies in step.
- Match the other SDKs on behavior: helper and option names, defaults, wire values, retry rules, credential precedence, and environment variables. Take structure, naming style, and API shape from this language. Put a divergence in the PR description, not in a code comment.
- Something presented as immutable can't be changed by the caller. Don't hand out a reference that lets them.
- A helper that makes requests hangs off the resource it belongs to.

### Examples

- An example is a runnable program against a real backend. It uses only the public API, reads credentials and configuration from the environment, and has no debug output or workarounds.
- A new public helper usually comes with an example.

## Rust

### Overview

- `src/resources/` has a handle per resource, with its methods. `src/types/` mirrors it, with each method's params and the models.
- `src/dispatch/` is the one request loop: headers, retries, deadlines, redirects and error mapping. Every method goes through it.
- `src/transport/` is the seam to the HTTP client and the timer. The crate builds without reqwest and tokio, so nothing outside the `reqwest` and `rt-tokio` features names them.
- The version lives in `Cargo.toml` and `Cargo.lock`. A dependency of generated code is changed in the generator. Other features, dependencies and examples are added to `Cargo.toml`, with dependencies sorted by name; then run `./scripts/lock`.

### Build, test, lint

- For a quick check, the tools to call directly are `cargo fmt`, `cargo clippy` and `cargo test`. `./scripts/lint` and `./scripts/test` also run without the default features.
- `tests/resources` needs the mock server. With `SKIP_MOCK_TESTS=true`, its tests return at once and check nothing. Everything else in `tests/` needs nothing running.
- The README's examples compile as doc tests, and so do the ones in doc comments.
- The oldest supported compiler is `rust-version` in `Cargo.toml`. CI builds with it.

### Public API

- Anything with a public path from the crate root is public. New things start as `pub(crate)`.
- Public structs and enums are `#[non_exhaustive]`, or have private fields, so that a new field, variant or enum value is not a breaking change. An enum or a union keeps what it doesn't know in `Unknown` (`Other` where the spec allows any text).
- A reply is checked when it is read, since a plain field can't represent a missing value. For the generated types this takes the place of the shared rule against rejecting a response; helpers add no checks of their own, and a long-running helper reads leniently. A field that the spec makes required on a released type goes in `kept_optional`.
- A type that requires two or more values has a `builder()`, which sets each by name, and no `new()`. A type whose only value is a boolean, a date or nullable has no `new()` either. A tagged union that callers send has a function for each variant that takes at most four values, no two of one type, such as `ContentBlockParam::text("Hi")`. The spec's `x-stainless-rust-positional-constructor` makes exceptions.
- `new()` takes what is required, as `impl Into<…>`, in the spec's order. JSON beside another value takes its exact type. What is optional is a chained setter, which usually takes an `Option` too. A number or boolean that is sent takes its exact type, because `true` converts into a number.
- A method takes one argument, its params, so that an optional parameter can be added later.
- A public type is `Debug`, and `Clone`, `Send` and `Sync` where it can be. A future that a method returns is `Send`. `src/lib.rs` asserts the ones callers rely on.
- A method takes `impl IntoParams<Params>` and does not clone params that it only reads. One whose body is not JSON, such as an upload, takes `Params` or `impl Into<Params>`.
- Deprecate with `#[deprecated(note = "use …")]`.
- Types from another crate in the public API tie our major version to theirs. Add one only on purpose.
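A minimal sketch of an enum that keeps unknown values, together with one way to assert traits at compile time. `Finish` and its wire values are hypothetical, and the assertions in `src/lib.rs` may be written differently.

```rust
use std::fmt::Debug;

/// Hypothetical enum. A new variant is not a breaking change for callers.
#[derive(Debug, Clone, PartialEq)]
#[non_exhaustive]
pub enum Finish {
    Done,
    Truncated,
    /// Keeps a value that this version does not know.
    Unknown(String),
}

impl From<&str> for Finish {
    fn from(value: &str) -> Self {
        // Assumed wire values.
        match value {
            "done" => Finish::Done,
            "truncated" => Finish::Truncated,
            other => Finish::Unknown(other.to_string()),
        }
    }
}

// Never called. It stops compiling if `Finish` loses one of these traits.
const _: fn() = || {
    fn assert_traits<T: Debug + Clone + Send + Sync>() {}
    assert_traits::<Finish>();
};
```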

### Errors

- Library code doesn't panic on what the API, the network or the environment gives it.
- A message says what happened in lower case, without a full stop.
- `Debug` and `Display` never show a credential.
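One way to keep a credential out of `Debug` output is a wrapper type with a hand-written `Debug`, so that types that contain it can still derive theirs. `ApiKey` and `Config` are hypothetical names.

```rust
use std::fmt;

/// Hypothetical wrapper around a secret.
#[derive(Clone)]
pub struct ApiKey(String);

impl ApiKey {
    pub fn new(key: impl Into<String>) -> Self {
        Self(key.into())
    }

    /// Only the crate reads the raw value, for example to build a header.
    pub(crate) fn expose(&self) -> &str {
        &self.0
    }
}

impl fmt::Debug for ApiKey {
    fn fmt(&self, f: &mut fmt::Formatter<'_>) -> fmt::Result {
        f.write_str("ApiKey(<redacted>)")
    }
}

/// The derived `Debug` calls the redacting one for `api_key`.
#[derive(Debug, Clone)]
pub struct Config {
    pub base_url: String,
    pub api_key: ApiKey,
}
```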

### Style notes

- A module with child modules is `foo/mod.rs`, not `foo.rs` beside `foo/`.
- One `use` for each crate, in examples too. `./scripts/format` combines them in code; a plain `cargo fmt` does not.
- `json!` is laid out like JSON: `json!({ "a": 1 })` on one line if it fits, otherwise one key per line. rustfmt leaves it alone.
- In the library, `unsafe` is forbidden and `clippy::pedantic` is on. The crate's exceptions are in `src/lib.rs`, each with its reason. Any other `allow` goes on the one item it is for.
- Public items have a doc comment whose first line stands alone, because an editor's hover shows it first. `# Errors` names what can go wrong.
- Doc links are written `` [`Type`] ``, so that rustdoc checks them.
- Examples use `?`, not `unwrap`.
- A value from a set that we know is an enum, not a string that code compares.
- Write a message where it is printed or returned, not in a `const`.

### Tests

- Generated code is tested by generated tests, so a test of it is added in the generator. Hand-written tests are for hand-written code.
- A test of what goes on the wire starts a scripted server from `tests/support` and asserts on the request it got.
- A test that must also run without reqwest uses `transport::mock`: `MockHttpClient` for the answers, and `InstantSleep` for the waits.

## Rules the Claude SDKs share

### Stable and beta

- Stable and beta are parallel copies: the generated types, and the hand-written helpers over them. When you change one, check whether its stable or beta twin needs the same change.
- The ways to create a message are copies too. Behavior added to `create` usually belongs on the streaming, parsing, and tool-runner entry points.

### Headers

- The headers that hold a list are `anthropic-beta` and `x-stainless-helper`, both comma-joined. Merge `x-stainless-helper` through the existing helper.
- A method for a beta API adds that API's `anthropic-beta` value by default, joined with the caller's betas. A helper that needs a beta adds it the same way. It doesn't ask the caller to add it.
- The `x-stainless-helper` values are shared with the other SDKs, and telemetry matches on them, so don't rename one.
- Matching the other SDKs also covers header semantics, model-visible strings, and helper shapes such as the accumulated stream returning the non-streaming `Message`. Where this SDK has them, it covers client-side policies such as the non-streaming `max_tokens`/timeout guard too.
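A minimal sketch of how a comma-joined header can be appended to and de-duplicated. `merge_list_header` is a hypothetical name for illustration, so real code still goes through the existing helper.

```rust
/// Appends `added` to the caller's header value, dropping duplicates and
/// keeping the first position of each value (hypothetical function).
pub fn merge_list_header<'a>(existing: Option<&'a str>, added: &[&'a str]) -> String {
    let current = existing.into_iter().flat_map(|header| header.split(',')).map(str::trim);
    let mut values: Vec<&str> = Vec::new();
    for value in current.chain(added.iter().copied()) {
        if !value.is_empty() && !values.contains(&value) {
            values.push(value);
        }
    }
    values.join(",")
}
```

For example, merging `["b", "c"]` into `"a, b"` returns `"a,b,c"`, so the caller's values survive and none is sent twice.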

### Errors

- An error body has `error.type`, `error.message`, and `error.details`, and `error.details.error_code` names the specific failure. Every error for an API response exposes all four, whichever class it is.
- An `error` event in a stream arrives after a 200 response, so it never gets the class for a status or a code. Tell those failures apart by the `error.type` in the event.
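A minimal sketch of telling stream failures apart by `error.type`. `StreamFailure` and `FailureKind` are hypothetical, and the two type strings are assumptions to check against the API docs.

```rust
#[derive(Debug, Clone, Copy, PartialEq)]
#[non_exhaustive]
pub enum FailureKind {
    Overloaded,
    RateLimit,
    Unknown,
}

/// Hypothetical error event. It has no status, because the response was a 200.
#[derive(Debug, Clone)]
pub struct StreamFailure {
    error_type: String,
}

impl StreamFailure {
    pub fn new(error_type: impl Into<String>) -> Self {
        Self { error_type: error_type.into() }
    }

    /// The raw `error.type` stays readable for every kind, known or not.
    pub fn error_type(&self) -> &str {
        &self.error_type
    }

    pub fn kind(&self) -> FailureKind {
        // Assumed `error.type` values.
        match self.error_type.as_str() {
            "overloaded_error" => FailureKind::Overloaded,
            "rate_limit_error" => FailureKind::RateLimit,
            _ => FailureKind::Unknown,
        }
    }
}
```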

### Models

- Examples use a current model ID, or the generated constant for one. Bedrock examples use an inference-profile model ID (a `global.` prefix, or a regional one such as `us.`).

### Platform clients

- Protocol translation for a platform (`model` into the URL, `anthropic_version` and `anthropic_beta` into the body) is mapping, not rewriting the request.
- A platform client never sends a first-party credential (`ANTHROPIC_API_KEY`, `ANTHROPIC_AUTH_TOKEN`, a profile) to the platform's host.
- A resource a platform doesn't serve is left off the client's type, or fails with an error that says so.
- The platform clients each resolve credentials and translate requests, so they are copies as well, and a fix to one goes to the others.
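A minimal sketch of translation as mapping: `model` moves into the URL, `anthropic_version` goes into the body, and every other key passes through unchanged. The path, the type and function names, the string map that stands in for a JSON body, and keeping a version that the caller already set are all assumptions.

```rust
use std::collections::BTreeMap;

/// Hypothetical translated request.
#[derive(Debug, PartialEq)]
pub struct PlatformRequest {
    pub path: String,
    pub body: BTreeMap<String, String>,
}

/// Returns `None` if the body has no `model` to put in the URL.
pub fn to_platform_request(
    mut body: BTreeMap<String, String>,
    version: &str,
) -> Option<PlatformRequest> {
    let model = body.remove("model")?;
    // Assumption: a version that the caller set is kept.
    body.entry("anthropic_version".to_string()).or_insert_with(|| version.to_string());
    // Hypothetical path, not any platform's real URL.
    Some(PlatformRequest { path: format!("/example/models/{model}/invoke"), body })
}
```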

### Streaming and tools

- The accumulators copy the `message_delta` fields by hand, and a missed field is dropped quietly, so that list needs a tripwire test. When codegen adds a field, handle it for stable and for beta, then update the tripwire.
- Apply a `message_delta` field only when it is present. An omitted key keeps the earlier value, and a present one replaces it, even an empty list. A `null` usage counter counts as omitted.
- Not every block has deltas. Some arrive complete in `content_block_start` (`redacted_thinking`, server-tool and MCP tool results), others as a placeholder plus one delta (compaction), and new block types keep appearing. So default to passing a whole block through.
- A failure inside a tool isn't an SDK failure. The tool runner sends it to the model as an `is_error` tool result.
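A minimal sketch of the `message_delta` rule. The types and field names are hypothetical. An outer `None` stands for an omitted key, and `Some(None)` stands for a key that is present and `null`.

```rust
/// Hypothetical accumulated state.
#[derive(Debug, Default, PartialEq)]
pub struct Snapshot {
    pub label: Option<String>,
    pub notes: Vec<String>,
    pub token_count: u64,
}

/// Hypothetical delta. The outer `Option` says whether the key was present.
#[derive(Debug, Default)]
pub struct Delta {
    pub label: Option<Option<String>>,
    pub notes: Option<Vec<String>>,
    pub token_count: Option<Option<u64>>,
}

impl Snapshot {
    pub fn apply(&mut self, delta: Delta) {
        // A present key replaces the earlier value.
        if let Some(label) = delta.label {
            self.label = label;
        }
        // An empty list is present, so it replaces the list too.
        if let Some(notes) = delta.notes {
            self.notes = notes;
        }
        // A `null` usage counter counts as omitted.
        if let Some(count) = delta.token_count.flatten() {
            self.token_count = count;
        }
    }
}
```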

## Rules the Claude SDKs and the CLI share

- An unreleased API feature has its own branch, and hand-written work for that feature targets it. Those branches get force-pushed, so rebase with `git rebase --onto <new-base> <old-base-sha>`.
