# Code of Conduct

## Our commitment

We are committed to providing a welcoming and respectful environment
for everyone who participates in this project, regardless of age,
body size, disability, ethnicity, gender identity and expression,
level of experience, nationality, personal appearance, race,
religion, or sexual identity and orientation.

## Expected behavior

- Use welcoming and inclusive language.
- Respect differing viewpoints and experiences.
- Accept constructive criticism gracefully.
- Focus on what is best for the community and the project.
- Show empathy toward other community members.

## Unacceptable behavior

- Harassment (public or private), intimidation, or discrimination in
  any form.
- Trolling, insulting or derogatory comments, and personal or
  political attacks.
- Publishing others' private information without explicit permission.
- Other conduct that could reasonably be considered inappropriate in
  a professional setting.

## Scope

This Code of Conduct applies to all project spaces, including
issues, pull requests, discussions, and any other communication
channels associated with this project. It also applies when an
individual is representing the project in public spaces.

## Reporting

If you experience or witness unacceptable behavior, contact
opensource@anthropic.com. All reports will be reviewed
promptly and confidentially.

## Enforcement

Participants who violate this Code of Conduct may be warned,
temporarily banned, or permanently barred from participating in the
project, as determined by the project maintainers. Maintainers who do
not follow or enforce this Code of Conduct may face the same
consequences.

## Attribution

This Code of Conduct is adapted from the Contributor Covenant,
version 2.1.
