# Contributing to the Anthropic SDK for Rust

Thank you for your interest in contributing. This document explains the process and what to expect.

## Contributor License Agreement

Before we can accept your contribution, you must sign our [Contributor License Agreement](CLA.md).
The CLA bot will prompt you on your first pull request; sign by replying to the bot's comment.
This is a one-time requirement per contributor.

If you are contributing on behalf of an employer that may have rights in your contribution, the employer should sign our Corporate CLA.
Contact opensource-cla@anthropic.com to arrange this.

## Getting started

### Prerequisites

You need [Rust](https://rustup.rs) 1.94.1 or later and a C compiler.
On Linux, you also need pkg-config and the OpenSSL headers (the `pkg-config` and `libssl-dev` packages on Debian and Ubuntu).
Running the tests also requires [Node.js](https://nodejs.org).
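
As a rough way to check these prerequisites, here is a minimal sketch.
The helpers `version_ge` and `check_prereqs` are hypothetical and not part of the repository.
The sketch assumes the C compiler is available as `cc` and that OpenSSL is registered with pkg-config as `openssl`.

```sh
# Hypothetical helper: succeeds if dotted version $1 is at least version $2.
version_ge() {
  # Sort numerically, field by field; the required minimum must come first.
  lowest=$(printf '%s\n%s\n' "$1" "$2" | sort -t. -k1,1n -k2,2n -k3,3n | head -n 1)
  [ "$lowest" = "$2" ]
}

# Hypothetical helper: prints each missing prerequisite and fails if any is missing.
check_prereqs() {
  rc=0
  # Assumption: the C compiler is installed as `cc`.
  for tool in rustc cargo cc node; do
    command -v "$tool" >/dev/null 2>&1 || { echo "missing: $tool"; rc=1; }
  done
  if command -v rustc >/dev/null 2>&1; then
    # The second field of `rustc --version` is the version number.
    v=$(rustc --version | cut -d' ' -f2)
    # Drop suffixes such as "-nightly" before comparing.
    version_ge "${v%%-*}" 1.94.1 || { echo "rustc $v is older than 1.94.1"; rc=1; }
  fi
  if [ "$(uname -s)" = Linux ]; then
    # Assumption: the OpenSSL pkg-config module is named `openssl`.
    pkg-config --exists openssl 2>/dev/null ||
      { echo "missing: pkg-config or OpenSSL headers"; rc=1; }
  fi
  return "$rc"
}

if check_prereqs; then echo "Prerequisites look OK."; fi
```

The numeric, field-by-field sort matters because a plain string comparison would rank 1.100.0 below 1.94.1.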

### Development setup

```sh
./scripts/bootstrap
cargo build
```

### Running tests

```sh
./scripts/test
```

## How to contribute

### Reporting issues

Open an issue on GitHub. When reporting a bug, include steps to reproduce, expected behavior, actual behavior, environment details, and relevant logs or error messages.
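
One way to gather environment details is sketched here.
The `collect_env` helper is hypothetical, and the choice of details (OS plus the Rust and Node.js toolchain versions) is an assumption about what is usually useful.

```sh
# Hypothetical helper: prints environment details to paste into a bug report.
collect_env() {
  echo "OS: $(uname -sr)"
  # Assumption: these are the tool versions most relevant to a report.
  for tool in rustc cargo node; do
    if command -v "$tool" >/dev/null 2>&1; then
      echo "$tool: $("$tool" --version)"
    else
      echo "$tool: not found"
    fi
  done
}

collect_env
```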

### Submitting pull requests

1. Fork the repository and create a branch from `main`.
2. Make your changes, following the code style guidelines below.
3. Add or update tests as appropriate.
4. Update documentation if your change affects public APIs or user-facing behavior.
5. Run the test suite and confirm all tests pass.
6. Open a pull request with a clear description of the change and its motivation.
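
The Git side of these steps could look like the following sketch.
It assumes you run it from the root of a clone of your fork, that the fork's remote is named `origin`, and that `./scripts/test` exits with a nonzero status on failure.
The helpers `start_branch` and `publish_branch` are hypothetical.

```sh
# Hypothetical helper for step 1: create branch $1 from main and switch to it.
start_branch() {
  git checkout -b "$1" main
}

# Hypothetical helper for step 5 and the push that precedes step 6.
# Assumptions: the fork's remote is `origin`, and ./scripts/test fails with a nonzero status.
publish_branch() {
  # Push only if the test suite passes.
  ./scripts/test && git push -u origin "$1"
}
```

For example, run `start_branch close-socket` (an illustrative branch name), commit your changes, run `publish_branch close-socket`, and then open the pull request on GitHub.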

Include a changelog entry in your pull request: add a new file in `.changelog/` (for example, `.changelog/close-socket.md`) containing a line such as `fix(client): close the socket on timeout`.
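
A minimal sketch of creating such an entry, assuming you are in the repository root and that one line per file is enough.
The `add_changelog_entry` helper is hypothetical.

```sh
# Hypothetical helper: writes message $2 to a new file .changelog/$1.md.
# Assumption: run from the repository root, one line per entry.
add_changelog_entry() {
  entry=".changelog/$1.md"
  # Each entry is a new file, so refuse to overwrite an existing one.
  if [ -e "$entry" ]; then
    echo "$entry already exists" >&2
    return 1
  fi
  mkdir -p .changelog && printf '%s\n' "$2" > "$entry"
}
```

For example, `add_changelog_entry close-socket 'fix(client): close the socket on timeout'` creates `.changelog/close-socket.md`.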

## Code style

We use rustfmt for formatting and Clippy for linting. Run `./scripts/format` and `./scripts/lint` before submitting.
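
To run these checks together with the test suite, you could use something like this sketch.
The `presubmit` helper is hypothetical; it assumes you are in the repository root and that each script exits with a nonzero status on failure.

```sh
# Hypothetical helper: runs the format, lint, and test scripts in order.
# Assumption: each script exits with a nonzero status on failure.
presubmit() {
  for step in format lint test; do
    echo "==> ./scripts/$step"
    # Stop at the first failing step.
    "./scripts/$step" || return 1
  done
}
```

Running the formatter first means the linter and the tests see the code as it will be submitted.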

## Review process

All pull requests require review from at least one maintainer before merging.

## Questions

If you have a question, open an issue on GitHub.
