# Anthropic SDK for Rust

[![crates.io](https://img.shields.io/crates/v/anthropic.svg)](https://crates.io/crates/anthropic)
[![docs.rs](https://img.shields.io/docsrs/anthropic.svg)](https://docs.rs/anthropic)

> [!IMPORTANT]
> As of version 0.1.0, the `anthropic` crate is developed and maintained by Anthropic, and its API differs from 0.0.x. Versions 0.0.9 and below were a community-built SDK by Abdelhamid Bakhta ([@AbdelStark](https://github.com/AbdelStark)), who kindly handed over the crate name. We're grateful to Abdelhamid for serving the Rust community before we published our own SDK. The community-built SDK is now archived, but you can keep using it with `anthropic = "0.0.9"`.

> [!NOTE]
> **Public beta.** This SDK is pre-release software licensed under Apache 2.0. Use of the Claude API is governed by your agreement with Anthropic.
>
> As development continues, new releases may include breaking changes that require updates to your code.
>
> **We'd love your feedback!** Please share any suggestions, bug reports, feature requests, or general thoughts by [filing an issue](https://github.com/anthropics/anthropic-sdk-rust/issues/new).

The Anthropic SDK for Rust provides access to the [Claude API](https://platform.claude.com/docs/en/api/overview) from Rust applications.

## Documentation

Full documentation is available at **[platform.claude.com/docs/en/api/sdks/rust](https://platform.claude.com/docs/en/api/sdks/rust)**.

The [crate reference on docs.rs](https://docs.rs/anthropic/latest/anthropic/) describes every type, method and Cargo feature.

## Installation

```sh
cargo add anthropic
cargo add tokio --features macros,rt-multi-thread # needed for #[tokio::main]
```

## Getting started

```rust,no_run
use anthropic::{
    Client,
    types::messages::{MessageCreateParams, MessageParam, Model},
};

#[tokio::main]
async fn main() -> anthropic::Result<()> {
    let client = Client::from_env()?; // reads ANTHROPIC_API_KEY

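    // Describe the request: model, conversation so far, and output limit.
    let params = MessageCreateParams::new(
        Model::ClaudeOpus5_6,
        [MessageParam::user("Hello, Claude")],
        1024, // maximum number of tokens to generate
    );

    // Send the request and print the text of the reply.
    let message = client.messages().create(params).await?;
    println!("{}", message.text());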
    Ok(())
}
```
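
Because `Client::from_env()` reads `ANTHROPIC_API_KEY`, you may want to report a missing or empty key in your own words before building the client. Here is a minimal sketch using only the standard library, assuming this variable is your only source of credentials. `check_var` and `check_api_key` are hypothetical helpers, not part of the SDK.

```rust
use std::env::{self, VarError};

/// Hypothetical helper: turns the result of an environment lookup into a
/// readable error. It never includes the value itself, so no secret is logged.
fn check_var(name: &str, value: Result<String, VarError>) -> Result<(), String> {
    match value {
        Ok(v) if !v.trim().is_empty() => Ok(()),
        Ok(_) => Err(format!("{name} is set but empty")),
        Err(VarError::NotPresent) => Err(format!("{name} is not set")),
        Err(VarError::NotUnicode(_)) => Err(format!("{name} is not valid Unicode")),
    }
}

/// Hypothetical helper. Assumption: the API key is the only credential in use.
fn check_api_key() -> Result<(), String> {
    let name = "ANTHROPIC_API_KEY";
    check_var(name, env::var(name))
}
```

One way to use it is at the top of `main`: `if let Err(e) = check_api_key() { eprintln!("{e}"); std::process::exit(1); }`. Passing the lookup result into `check_var` lets you test each case without modifying the process environment.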

## Requirements

You need Rust 1.94.1 or later, a C compiler for the default TLS library, and a [tokio](https://tokio.rs) runtime for the default HTTP client.
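
The Rust and tokio requirements could be expressed in an application's `Cargo.toml` roughly as follows. This is a sketch: the package name is hypothetical, and the edition and dependency version ranges are assumptions to adjust for your project.

```toml
[package]
name = "hello-claude"   # hypothetical package name
version = "0.1.0"
edition = "2024"        # assumption: use the edition your project targets
rust-version = "1.94.1" # minimum toolchain this package declares

[dependencies]
anthropic = "0.1" # assumption: a 0.1.x release
# Assumption: tokio 1.x. These features are what #[tokio::main] uses by default.
tokio = { version = "1", features = ["macros", "rt-multi-thread"] }
```

Setting `rust-version` makes Cargo report an unsupported toolchain up front. The C compiler is a system dependency, so it is installed outside of Cargo.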

## Contributing

This SDK is maintained by Anthropic.
See [CONTRIBUTING.md](./CONTRIBUTING.md).

## License

This project is licensed under the Apache License, Version 2.0. See the [LICENSE](LICENSE) file for details.
