# Review instructions

## Report these as Important, in addition to functional bugs

- A violation of this repository's `CLAUDE.md`. Quote the rule
- A new public name, parameter or option that the PR description does not list
- A new hand-written public name, parameter or option with a word in the wrong
  case, unless it overrides or implements an existing one, or is the same option
  on another client. In PascalCase and camelCase:
  - An initialism must be written like a word (`ApiKey`, `AwsClient`, `UserId`)
  - A product name that isn't an initialism must keep its capitals (`GitLab`)
- A behavior change that still applies with the PR's feature switched off
- A client-side copy of validation that the API already performs
- A new runtime check that the code could proceed without, either of an API
  response (including a model's tool input) or of the type of input the caller's
  types already cover, even in a language that doesn't enforce those types. A
  clearer error for a value that would fail anyway doesn't justify the check, and
  neither does being more idiomatic or more robust. This rule doesn't cover:
  - A null check on an optional value
  - A check on a value that decides a security or permission question
  - A tool runner parsing a model's tool input into the tool's declared type
  - Reading into an error body that may not be an object, where that read would
    otherwise throw. The fields it reads must still pass through as-is
- Code that validates, reorders, defaults or drops part of a request the caller
  built
- Code that fails on an enum member, union variant or field this version does
  not know
- A fix made to only one copy of logic that exists more than once
- A behavior change with no test that fails before the change and passes after it
- A hand-written list of fields, variants or names that generated code also
  carries, where a missed member would cause a bug and no tripwire test fails
  when a member is missed
- A comment that restates the code, or that runs past three lines on a symbol
  that is not public
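
The rules on unknown enum members and hand-written lists can be hard to picture,
so here is a minimal sketch of code that would pass both. `JobStatus`, its
members, `KNOWN`, `LABELS` and `missing_labels` are hypothetical names, and the
sketch assumes the generated code exposes its list of wire names.

```rust
/// Hypothetical stand-in for a generated enum; its members are assumptions.
#[derive(Debug, Clone, PartialEq, Eq)]
#[non_exhaustive]
pub enum JobStatus {
    Queued,
    Done,
    /// A member this version does not know, kept as the API sent it.
    Unknown(String),
}

impl JobStatus {
    /// Assumed generated list of the wire names this version knows.
    pub const KNOWN: &'static [&'static str] = &["queued", "done"];

    /// Maps a wire name to a member and never fails on a new name.
    pub fn from_wire(name: &str) -> Self {
        match name {
            "queued" => JobStatus::Queued,
            "done" => JobStatus::Done,
            other => JobStatus::Unknown(other.to_owned()),
        }
    }
}

/// Hypothetical hand-written table keyed by the same wire names.
pub const LABELS: &[(&str, &str)] = &[("queued", "Waiting"), ("done", "Finished")];

/// Returns the generated names that the hand-written table has missed.
pub fn missing_labels() -> Vec<&'static str> {
    JobStatus::KNOWN
        .iter()
        .copied()
        .filter(|name| !LABELS.iter().any(|(key, _)| key == name))
        .collect()
}

/// Tripwire: fails once `KNOWN` gains a name that `LABELS` lacks.
#[test]
fn every_known_status_has_a_label() {
    assert!(missing_labels().is_empty());
}
```

The tripwire compares against the generated list rather than a second
hand-written one, so regenerating the code is enough to trip it.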

## Don't report these

- A missing runtime check of an API response, a missing runtime type check of
  input the caller's types cover, or missing client-side validation. Don't
  suggest one as an idiom or for robustness. The exceptions are:
  - A value that decides a security or permission question
  - Reading into an error body that may not be an object, where that read would
    otherwise throw. The fields it reads must still pass through as-is
- What an application can do to its own process, credentials or telemetry
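
A small sketch of where the line might fall between a value that passes through
unchecked and a value that decides a permission question. `ToolGrant`, its
fields, the `"write"` value and both functions are hypothetical.

```rust
/// Hypothetical API response; the fields are assumptions for illustration.
#[derive(Debug, Clone)]
#[non_exhaustive]
pub struct ToolGrant {
    pub max_calls: i64,
    pub access: String,
}

/// Passes the value through with no range check, even if it looks odd.
pub fn max_calls(grant: &ToolGrant) -> i64 {
    grant.max_calls
}

/// Decides a permission: only the exact value "write" (assumed) grants it.
pub fn may_write(grant: &ToolGrant) -> bool {
    grant.access == "write"
}
```

Under these rules, the missing range check in `max_calls` is not worth a report.
A `may_write` that granted access without checking the value would be.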

## This repository's own rules

The generator writes everything in this file outside this section. Rules for
reviewing this repository's hand-written code go in this section, and a change
anywhere else in the file belongs in the generator.

### Report these as Important, in addition to functional bugs

- `unwrap`, `expect`, indexing or `panic!` on a value that comes from the API,
  the network, a file or the environment
- JSON from outside the program read with `serde_json::from_*` into a `Value` or
  a caller's type, where `crate::wire` already has the reader
- A public struct or enum that cannot gain a field or a variant
- An option passed by position, or a trait method or closure that callers write
  and that has no request or context type where new inputs can be added
- A type from another crate in the public API that `CLAUDE.md` does not name and
  that is not behind a Cargo feature
- A future or stream that is not `Send`, or a lock held across an `.await`
- Blocking work, `std::time::Instant` or `tokio::time` where the client's timer
  or `crate::time` would serve
- Code outside a Cargo feature that names something the feature brings in
- A doc block marked `ignore`
- A helper that a `match`, a standard trait or a generated method already covers
- A `From` that can fail or silently drops data, or a new `macro_rules!` in `src`
- An error type with a variant that the function cannot return
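
As a sketch, the code below satisfies several of these rules at once: types
that can grow, a context type for a trait callers write, `TryFrom` for a
conversion that can fail, and no `unwrap` on outside input. `RetryOptions`,
`RetryContext`, `RetryPolicy` and `InvalidRetries` are hypothetical names, not
this repository's API.

```rust
use std::convert::TryFrom;
use std::fmt;

/// Hypothetical options; `#[non_exhaustive]` leaves room for new fields.
#[derive(Debug, Clone, Default, PartialEq, Eq)]
#[non_exhaustive]
pub struct RetryOptions {
    pub max_retries: u8,
}

/// Hypothetical context type, so new inputs don't change the trait method.
#[derive(Debug, Clone)]
#[non_exhaustive]
pub struct RetryContext {
    pub retries_so_far: u8,
}

/// Hypothetical trait for callers to implement.
pub trait RetryPolicy {
    fn should_retry(&self, ctx: &RetryContext) -> bool;
}

impl RetryPolicy for RetryOptions {
    fn should_retry(&self, ctx: &RetryContext) -> bool {
        ctx.retries_so_far < self.max_retries
    }
}

/// Hypothetical error for the one way the conversion can fail.
#[derive(Debug, Clone, PartialEq, Eq)]
#[non_exhaustive]
pub struct InvalidRetries {
    pub raw: String,
}

impl fmt::Display for InvalidRetries {
    fn fmt(&self, f: &mut fmt::Formatter<'_>) -> fmt::Result {
        write!(f, "not a retry count: {:?}", self.raw)
    }
}

impl std::error::Error for InvalidRetries {}

// Text from the environment may not parse, so this is `TryFrom`, not `From`.
impl TryFrom<&str> for RetryOptions {
    type Error = InvalidRetries;

    fn try_from(raw: &str) -> Result<Self, Self::Error> {
        raw.parse::<u8>()
            .map(|max_retries| RetryOptions { max_retries })
            .map_err(|_| InvalidRetries { raw: raw.to_owned() })
    }
}
```

The error is a struct rather than a shared enum, so it carries no variant that
`try_from` cannot return.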

### Don't report these

- A `_` arm that skips block or event kinds the code has no use for
- `clone` of a `Client` or of a resource handle
- Reading a `serde_json::Value` by key (`value["key"]`), which gives `null` for a
  missing key and does not panic
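
A minimal sketch of the first item, showing code that should not be
reported. `DemoEvent` and `collect_text` are hypothetical.

```rust
/// Hypothetical stream event.
#[derive(Debug, Clone)]
#[non_exhaustive]
pub enum DemoEvent {
    TextDelta(String),
    Ping,
    Done,
}

/// Joins the text deltas and skips every other kind of event.
pub fn collect_text(events: &[DemoEvent]) -> String {
    let mut text = String::new();
    for event in events {
        match event {
            DemoEvent::TextDelta(delta) => text.push_str(delta),
            _ => {}
        }
    }
    text
}
```

The `_` arm keeps working when a new event kind is added.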
