# Security Policy

## Reporting a vulnerability

If you discover a security vulnerability in this project, please report it privately by email or through HackerOne. Do not open a public GitHub issue.

Email: security@anthropic.com

You can also report through our [HackerOne submission form](https://hackerone.com/4f1f16ba-10d3-4d09-9ecc-c721aad90f24/embedded_submissions/new).

Include as much of the following as you can: a description of the vulnerability, steps to reproduce, potential impact, and a suggested fix if you have one.

## Response

We will acknowledge your report and work with you on a timeline for a fix and disclosure.

## Scope

This policy applies to the code in this repository. Report vulnerabilities in third-party dependencies to the upstream maintainer, though we appreciate a heads-up if you believe the vulnerability also affects this project.

## Supported versions

| Version | Supported |
| ------- | --------- |
| latest  | Yes       |

## Disclosure

We follow coordinated disclosure. After a fix is available, we will publish a security advisory on GitHub. We ask that reporters refrain from public disclosure until a fix has been released or 90 days have passed from the initial report, whichever comes first.
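
The "whichever comes first" rule can be sketched as a small date calculation. This is a minimal illustration, assuming the 90 days are calendar days counted from the date of the initial report; the function name, its parameters, and the sample dates are hypothetical and not part of this project.

```python
from datetime import date, timedelta
from typing import Optional

# Assumption: the 90-day window is counted in calendar days.
EMBARGO_DAYS = 90


def earliest_disclosure_date(reported: date, fix_released: Optional[date] = None) -> date:
    """Hypothetical helper: the earlier of the fix release and the 90-day mark."""
    deadline = reported + timedelta(days=EMBARGO_DAYS)
    if fix_released is None:
        # No fix has shipped yet, so only the 90-day mark applies.
        return deadline
    return min(fix_released, deadline)


# Hypothetical dates, for illustration only.
print(earliest_disclosure_date(date(2025, 1, 10)))                     # 2025-04-10
print(earliest_disclosure_date(date(2025, 1, 10), date(2025, 2, 20)))  # 2025-02-20
```

Under this reading, an early fix shortens the wait, while a late fix does not extend it past the 90-day mark.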

## Recognition

With your permission, we will acknowledge your contribution in the security advisory.
