# API

This page lists every client method, grouped by resource. Awaiting a call returns the type shown in the Returns column.

## [`client.messages()`](src/resources/messages/mod.rs)

| Method                                   | Endpoint                         | Returns                           |
| ---------------------------------------- | -------------------------------- | --------------------------------- |
| `create(MessageCreateParams)`            | `POST /v1/messages`              | `Message`                         |
| `create_stream(MessageCreateParams)`     | `POST /v1/messages`              | `EventStream<MessageStreamEvent>` |
| `count_tokens(MessageCountTokensParams)` | `POST /v1/messages/count_tokens` | `MessageTokensCount`              |
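
`create` and `create_stream` share an endpoint but differ in what they return: one `Message` versus a stream of events. Assuming the stream is delivered as server-sent events, a minimal sketch of the framing step that would precede decoding into `MessageStreamEvent` looks like this. `RawEvent` and `parse_sse` are hypothetical names, not part of the client.

```rust
// Hypothetical type: one framed event, before any JSON decoding.
#[derive(Debug, PartialEq)]
struct RawEvent {
    event: String,
    data: String,
}

// Assumption: the body uses server-sent events framing with LF or CRLF line endings.
fn parse_sse(body: &str) -> Vec<RawEvent> {
    let mut events = Vec::new();
    let mut name = String::new();
    let mut data: Vec<&str> = Vec::new();
    for line in body.lines() {
        if line.is_empty() {
            // A blank line ends the event; events with no data lines are skipped.
            if !data.is_empty() {
                let event = if name.is_empty() { "message".to_string() } else { name.clone() };
                events.push(RawEvent { event, data: data.join("\n") });
            }
            name.clear();
            data.clear();
            continue;
        }
        // Split "field: value" and drop at most one leading space from the value.
        let (field, value) = line.split_once(':').unwrap_or((line, ""));
        let value = value.strip_prefix(' ').unwrap_or(value);
        match field {
            "event" => name = value.to_string(),
            "data" => data.push(value),
            // Comment lines (empty field name) and other fields are ignored here.
            _ => {}
        }
    }
    events
}
```

A trailing event with no terminating blank line is dropped, so a connection cut mid-event never yields a partial payload.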

## [`client.messages().batches()`](src/resources/messages/batches.rs)

| Method                          | Endpoint                                              | Returns                                       |
| ------------------------------- | ----------------------------------------------------- | --------------------------------------------- |
| `create(BatchCreateParams)`     | `POST /v1/messages/batches`                           | `MessageBatch`                                |
| `retrieve(BatchRetrieveParams)` | `GET /v1/messages/batches/{message_batch_id}`         | `MessageBatch`                                |
| `list(BatchListParams)`         | `GET /v1/messages/batches`                            | `Page<MessageBatch>`                          |
| `delete(BatchDeleteParams)`     | `DELETE /v1/messages/batches/{message_batch_id}`      | `DeletedMessageBatch`                         |
| `cancel(BatchCancelParams)`     | `POST /v1/messages/batches/{message_batch_id}/cancel` | `MessageBatch`                                |
| `results(BatchResultsParams)`   | `GET /v1/messages/batches/{message_batch_id}/results` | `JsonlStream<MessageBatchIndividualResponse>` |
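
`results` returns a `JsonlStream`, which suggests one JSON document per line. Network chunks need not align with line breaks, so a reader has to buffer partial lines. This is a minimal sketch of that buffering under the JSON Lines assumption; `JsonlSplitter` is a hypothetical name, and decoding each record into `MessageBatchIndividualResponse` is left out.

```rust
use std::string::FromUtf8Error;

// Hypothetical helper: turns arbitrary byte chunks into complete lines.
#[derive(Default)]
struct JsonlSplitter {
    buffer: Vec<u8>,
}

impl JsonlSplitter {
    // Appends a chunk and returns every line that is now complete.
    fn push(&mut self, chunk: &[u8]) -> Result<Vec<String>, FromUtf8Error> {
        self.buffer.extend_from_slice(chunk);
        let mut records = Vec::new();
        while let Some(pos) = self.buffer.iter().position(|&b| b == b'\n') {
            let line: Vec<u8> = self.buffer.drain(..=pos).collect();
            let text = String::from_utf8(line)?;
            let text = text.trim();
            // Blank lines carry no record.
            if !text.is_empty() {
                records.push(text.to_string());
            }
        }
        Ok(records)
    }

    // Returns the last record when the stream does not end with a newline.
    fn finish(self) -> Result<Option<String>, FromUtf8Error> {
        let text = String::from_utf8(self.buffer)?;
        let text = text.trim();
        Ok(if text.is_empty() { None } else { Some(text.to_string()) })
    }
}
```

Buffering bytes rather than strings keeps a multi-byte UTF-8 character intact when a chunk boundary splits it.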

## [`client.models()`](src/resources/models.rs)

| Method                          | Endpoint                    | Returns           |
| ------------------------------- | --------------------------- | ----------------- |
| `retrieve(ModelRetrieveParams)` | `GET /v1/models/{model_id}` | `ModelInfo`       |
| `list(ModelListParams)`         | `GET /v1/models`            | `Page<ModelInfo>` |
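
Every `list` method returns a `Page<T>` rather than the full collection. Assuming cursor-style pagination, collecting all items could be sketched as follows. `MockPage`, its `data` and `next_cursor` fields, and `collect_all` are hypothetical, and the fetch step is synchronous to keep the loop visible; the real `Page` may expose its own iteration helpers.

```rust
// Hypothetical page shape: the real Page<T> fields may differ.
struct MockPage<T> {
    data: Vec<T>,
    next_cursor: Option<String>,
}

// Calls `fetch` with no cursor first, then with each returned cursor until none is left.
fn collect_all<T, E, F>(mut fetch: F) -> Result<Vec<T>, E>
where
    F: FnMut(Option<&str>) -> Result<MockPage<T>, E>,
{
    let mut items = Vec::new();
    let mut cursor: Option<String> = None;
    loop {
        // The first error aborts the loop and is returned to the caller.
        let page = fetch(cursor.as_deref())?;
        items.extend(page.data);
        match page.next_cursor {
            Some(next) => cursor = Some(next),
            None => return Ok(items),
        }
    }
}
```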

## [`client.files()`](src/resources/files.rs)

| Method                                          | Endpoint                          | Returns              |
| ----------------------------------------------- | --------------------------------- | -------------------- |
| `list(FileListParams)`                          | `GET /v1/files`                   | `Page<FileMetadata>` |
| `delete(FileDeleteParams)`                      | `DELETE /v1/files/{file_id}`      | `DeletedFile`        |
| `download(FileDownloadParams)`                  | `GET /v1/files/{file_id}/content` | `ByteStream`         |
| `retrieve_metadata(FileRetrieveMetadataParams)` | `GET /v1/files/{file_id}`         | `FileMetadata`       |
| `upload(FileUploadParams)`                      | `POST /v1/files`                  | `FileMetadata`       |

## [`client.skills()`](src/resources/skills/mod.rs)

| Method                          | Endpoint                       | Returns        |
| ------------------------------- | ------------------------------ | -------------- |
| `create(SkillCreateParams)`     | `POST /v1/skills`              | `Skill`        |
| `retrieve(SkillRetrieveParams)` | `GET /v1/skills/{skill_id}`    | `Skill`        |
| `list(SkillListParams)`         | `GET /v1/skills`               | `Page<Skill>`  |
| `delete(SkillDeleteParams)`     | `DELETE /v1/skills/{skill_id}` | `DeletedSkill` |

## [`client.skills().versions()`](src/resources/skills/versions.rs)

| Method                            | Endpoint                                          | Returns               |
| --------------------------------- | ------------------------------------------------- | --------------------- |
| `create(VersionCreateParams)`     | `POST /v1/skills/{skill_id}/versions`             | `SkillVersion`        |
| `retrieve(VersionRetrieveParams)` | `GET /v1/skills/{skill_id}/versions/{version}`    | `SkillVersion`        |
| `list(VersionListParams)`         | `GET /v1/skills/{skill_id}/versions`              | `Page<SkillVersion>`  |
| `delete(VersionDeleteParams)`     | `DELETE /v1/skills/{skill_id}/versions/{version}` | `DeletedSkillVersion` |
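
Braced segments such as `{skill_id}` and `{version}` are path placeholders. Since each method takes a single params value, the placeholder values presumably come from it. A minimal sketch of the substitution, assuming each value is percent-encoded as one path segment; `expand_path` and `encode_segment` are hypothetical names, not client functions.

```rust
// Percent-encodes every byte outside the RFC 3986 unreserved set.
fn encode_segment(value: &str) -> String {
    let mut out = String::new();
    for byte in value.bytes() {
        match byte {
            b'A'..=b'Z' | b'a'..=b'z' | b'0'..=b'9' | b'-' | b'.' | b'_' | b'~' => {
                out.push(byte as char)
            }
            _ => out.push_str(&format!("%{:02X}", byte)),
        }
    }
    out
}

// Hypothetical helper: replaces each `{name}` segment with its encoded value.
fn expand_path(template: &str, params: &[(&str, &str)]) -> Result<String, String> {
    let segments: Result<Vec<String>, String> = template
        .split('/')
        .map(|segment| {
            match segment.strip_prefix('{').and_then(|s| s.strip_suffix('}')) {
                Some(name) => params
                    .iter()
                    .find(|(key, _)| *key == name)
                    .map(|(_, value)| encode_segment(value))
                    .ok_or_else(|| format!("missing path parameter: {}", name)),
                // Literal segments pass through unchanged.
                None => Ok(segment.to_string()),
            }
        })
        .collect();
    Ok(segments?.join("/"))
}
```

Encoding per segment means a `/` inside a value becomes `%2F` and cannot add an extra path segment.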

## [`client.user_profiles()`](src/resources/user_profiles/mod.rs)

| Method                                | Endpoint                                     | Returns              |
| ------------------------------------- | -------------------------------------------- | -------------------- |
| `create(UserProfileCreateParams)`     | `POST /v1/user_profiles`                     | `UserProfile`        |
| `retrieve(UserProfileRetrieveParams)` | `GET /v1/user_profiles/{user_profile_id}`    | `UserProfile`        |
| `update(UserProfileUpdateParams)`     | `POST /v1/user_profiles/{user_profile_id}`   | `UserProfile`        |
| `list(UserProfileListParams)`         | `GET /v1/user_profiles`                      | `Page<UserProfile>`  |
| `delete(UserProfileDeleteParams)`     | `DELETE /v1/user_profiles/{user_profile_id}` | `DeletedUserProfile` |

## [`client.user_profiles().action_urls()`](src/resources/user_profiles/action_urls.rs)

| Method                          | Endpoint                                               | Returns                |
| ------------------------------- | ------------------------------------------------------ | ---------------------- |
| `create(ActionUrlCreateParams)` | `POST /v1/user_profiles/{user_profile_id}/action_urls` | `UserProfileActionUrl` |

## [`client.organization()`](src/resources/organization/mod.rs)

| Method                                 | Endpoint                   | Returns            |
| -------------------------------------- | -------------------------- | ------------------ |
| `retrieve(OrganizationRetrieveParams)` | `GET /v1/organizations/me` | `OrganizationInfo` |

## [`client.organization().api_keys()`](src/resources/organization/api_keys.rs)

| Method                           | Endpoint                                       | Returns        |
| -------------------------------- | ---------------------------------------------- | -------------- |
| `retrieve(ApiKeyRetrieveParams)` | `GET /v1/organizations/api_keys/{api_key_id}`  | `ApiKey`       |
| `update(ApiKeyUpdateParams)`     | `POST /v1/organizations/api_keys/{api_key_id}` | `ApiKey`       |
| `list(ApiKeyListParams)`         | `GET /v1/organizations/api_keys`               | `Page<ApiKey>` |

## [`client.organization().external_keys()`](src/resources/organization/external_keys.rs)

| Method                                | Endpoint                                                          | Returns                       |
| ------------------------------------- | ----------------------------------------------------------------- | ----------------------------- |
| `create(ExternalKeyCreateParams)`     | `POST /v1/organizations/external_keys`                            | `ExternalKey`                 |
| `retrieve(ExternalKeyRetrieveParams)` | `GET /v1/organizations/external_keys/{external_key_id}`           | `ExternalKey`                 |
| `update(ExternalKeyUpdateParams)`     | `POST /v1/organizations/external_keys/{external_key_id}`          | `ExternalKey`                 |
| `list(ExternalKeyListParams)`         | `GET /v1/organizations/external_keys`                             | `Page<ExternalKey>`           |
| `delete(ExternalKeyDeleteParams)`     | `DELETE /v1/organizations/external_keys/{external_key_id}`        | `ExternalKeyDeleteResponse`   |
| `validate(ExternalKeyValidateParams)` | `POST /v1/organizations/external_keys/{external_key_id}/validate` | `ExternalKeyValidateResponse` |

## [`client.organization().federation().issuers()`](src/resources/organization/federation/issuers.rs)

| Method                           | Endpoint                                                                   | Returns                  |
| -------------------------------- | -------------------------------------------------------------------------- | ------------------------ |
| `create(IssuerCreateParams)`     | `POST /v1/organizations/federation_issuers`                                | `FederationIssuer`       |
| `retrieve(IssuerRetrieveParams)` | `GET /v1/organizations/federation_issuers/{federation_issuer_id}`          | `FederationIssuer`       |
| `update(IssuerUpdateParams)`     | `POST /v1/organizations/federation_issuers/{federation_issuer_id}`         | `FederationIssuer`       |
| `list(IssuerListParams)`         | `GET /v1/organizations/federation_issuers`                                 | `Page<FederationIssuer>` |
| `archive(IssuerArchiveParams)`   | `POST /v1/organizations/federation_issuers/{federation_issuer_id}/archive` | `FederationIssuer`       |

## [`client.organization().federation().rules()`](src/resources/organization/federation/rules/mod.rs)

| Method                         | Endpoint                                                               | Returns                |
| ------------------------------ | ---------------------------------------------------------------------- | ---------------------- |
| `create(RuleCreateParams)`     | `POST /v1/organizations/federation_rules`                              | `FederationRule`       |
| `retrieve(RuleRetrieveParams)` | `GET /v1/organizations/federation_rules/{federation_rule_id}`          | `FederationRule`       |
| `update(RuleUpdateParams)`     | `POST /v1/organizations/federation_rules/{federation_rule_id}`         | `FederationRule`       |
| `list(RuleListParams)`         | `GET /v1/organizations/federation_rules`                               | `Page<FederationRule>` |
| `archive(RuleArchiveParams)`   | `POST /v1/organizations/federation_rules/{federation_rule_id}/archive` | `FederationRule`       |

## [`client.organization().federation().rules().workspaces()`](src/resources/organization/federation/rules/workspaces.rs)

| Method                          | Endpoint                                                                                   | Returns                         |
| ------------------------------- | ------------------------------------------------------------------------------------------ | ------------------------------- |
| `list(WorkspaceListParams)`     | `GET /v1/organizations/federation_rules/{federation_rule_id}/workspaces`                   | `Page<FederationRuleWorkspace>` |
| `add(WorkspaceAddParams)`       | `POST /v1/organizations/federation_rules/{federation_rule_id}/workspaces`                  | `FederationRuleWorkspace`       |
| `remove(WorkspaceRemoveParams)` | `DELETE /v1/organizations/federation_rules/{federation_rule_id}/workspaces/{workspace_id}` | `WorkspaceRemoveResponse`       |

## [`client.organization().invites()`](src/resources/organization/invites.rs)

| Method                           | Endpoint                                       | Returns                    |
| -------------------------------- | ---------------------------------------------- | -------------------------- |
| `create(InviteCreateParams)`     | `POST /v1/organizations/invites`               | `OrganizationInvite`       |
| `retrieve(InviteRetrieveParams)` | `GET /v1/organizations/invites/{invite_id}`    | `OrganizationInvite`       |
| `list(InviteListParams)`         | `GET /v1/organizations/invites`                | `Page<OrganizationInvite>` |
| `delete(InviteDeleteParams)`     | `DELETE /v1/organizations/invites/{invite_id}` | `InviteDeleteResponse`     |

## [`client.organization().service_accounts()`](src/resources/organization/service_accounts/mod.rs)

| Method                                   | Endpoint                                                               | Returns                |
| ---------------------------------------- | ---------------------------------------------------------------------- | ---------------------- |
| `create(ServiceAccountCreateParams)`     | `POST /v1/organizations/service_accounts`                              | `ServiceAccount`       |
| `retrieve(ServiceAccountRetrieveParams)` | `GET /v1/organizations/service_accounts/{service_account_id}`          | `ServiceAccount`       |
| `update(ServiceAccountUpdateParams)`     | `POST /v1/organizations/service_accounts/{service_account_id}`         | `ServiceAccount`       |
| `list(ServiceAccountListParams)`         | `GET /v1/organizations/service_accounts`                               | `Page<ServiceAccount>` |
| `archive(ServiceAccountArchiveParams)`   | `POST /v1/organizations/service_accounts/{service_account_id}/archive` | `ServiceAccount`       |

## [`client.organization().service_accounts().workspaces()`](src/resources/organization/service_accounts/workspaces.rs)

| Method                          | Endpoint                                                                                   | Returns                               |
| ------------------------------- | ------------------------------------------------------------------------------------------ | ------------------------------------- |
| `list(WorkspaceListParams)`     | `GET /v1/organizations/service_accounts/{service_account_id}/workspaces`                   | `Page<ServiceAccountWorkspaceMember>` |
| `add(WorkspaceAddParams)`       | `POST /v1/organizations/service_accounts/{service_account_id}/workspaces`                  | `ServiceAccountWorkspaceMember`       |
| `remove(WorkspaceRemoveParams)` | `DELETE /v1/organizations/service_accounts/{service_account_id}/workspaces/{workspace_id}` | `WorkspaceRemoveResponse`             |

## [`client.organization().users()`](src/resources/organization/users.rs)

| Method                         | Endpoint                                   | Returns                  |
| ------------------------------ | ------------------------------------------ | ------------------------ |
| `retrieve(UserRetrieveParams)` | `GET /v1/organizations/users/{user_id}`    | `OrganizationUser`       |
| `update(UserUpdateParams)`     | `POST /v1/organizations/users/{user_id}`   | `OrganizationUser`       |
| `list(UserListParams)`         | `GET /v1/organizations/users`              | `Page<OrganizationUser>` |
| `remove(UserRemoveParams)`     | `DELETE /v1/organizations/users/{user_id}` | `UserRemoveResponse`     |

## [`client.organization().workspaces()`](src/resources/organization/workspaces/mod.rs)

| Method                              | Endpoint                                                   | Returns           |
| ----------------------------------- | ---------------------------------------------------------- | ----------------- |
| `create(WorkspaceCreateParams)`     | `POST /v1/organizations/workspaces`                        | `Workspace`       |
| `retrieve(WorkspaceRetrieveParams)` | `GET /v1/organizations/workspaces/{workspace_id}`          | `Workspace`       |
| `update(WorkspaceUpdateParams)`     | `POST /v1/organizations/workspaces/{workspace_id}`         | `Workspace`       |
| `list(WorkspaceListParams)`         | `GET /v1/organizations/workspaces`                         | `Page<Workspace>` |
| `archive(WorkspaceArchiveParams)`   | `POST /v1/organizations/workspaces/{workspace_id}/archive` | `Workspace`       |

## [`client.organization().workspaces().rate_limits()`](src/resources/organization/workspaces/rate_limits.rs)

| Method                          | Endpoint                                                                       | Returns                    |
| ------------------------------- | ------------------------------------------------------------------------------ | -------------------------- |
| `update(RateLimitUpdateParams)` | `POST /v1/organizations/workspaces/{workspace_id}/rate_limits/{rate_limit_id}` | `WorkspaceRateLimit`       |
| `list(RateLimitListParams)`     | `GET /v1/organizations/workspaces/{workspace_id}/rate_limits`                  | `Page<WorkspaceRateLimit>` |

## [`client.organization().workspaces().members()`](src/resources/organization/workspaces/members.rs)

| Method                           | Endpoint                                                               | Returns                 |
| -------------------------------- | ---------------------------------------------------------------------- | ----------------------- |
| `retrieve(MemberRetrieveParams)` | `GET /v1/organizations/workspaces/{workspace_id}/members/{user_id}`    | `WorkspaceMember`       |
| `update(MemberUpdateParams)`     | `POST /v1/organizations/workspaces/{workspace_id}/members/{user_id}`   | `WorkspaceMember`       |
| `list(MemberListParams)`         | `GET /v1/organizations/workspaces/{workspace_id}/members`              | `Page<WorkspaceMember>` |
| `add(MemberAddParams)`           | `POST /v1/organizations/workspaces/{workspace_id}/members`             | `WorkspaceMember`       |
| `remove(MemberRemoveParams)`     | `DELETE /v1/organizations/workspaces/{workspace_id}/members/{user_id}` | `MemberRemoveResponse`  |

## [`client.organization().workspaces().service_accounts()`](src/resources/organization/workspaces/service_accounts.rs)

| Method                                   | Endpoint                                                                                   | Returns                               |
| ---------------------------------------- | ------------------------------------------------------------------------------------------ | ------------------------------------- |
| `retrieve(ServiceAccountRetrieveParams)` | `GET /v1/organizations/workspaces/{workspace_id}/service_accounts/{service_account_id}`    | `ServiceAccountWorkspaceMember`       |
| `update(ServiceAccountUpdateParams)`     | `POST /v1/organizations/workspaces/{workspace_id}/service_accounts/{service_account_id}`   | `ServiceAccountWorkspaceMember`       |
| `list(ServiceAccountListParams)`         | `GET /v1/organizations/workspaces/{workspace_id}/service_accounts`                         | `Page<ServiceAccountWorkspaceMember>` |
| `add(ServiceAccountAddParams)`           | `POST /v1/organizations/workspaces/{workspace_id}/service_accounts`                        | `ServiceAccountWorkspaceMember`       |
| `remove(ServiceAccountRemoveParams)`     | `DELETE /v1/organizations/workspaces/{workspace_id}/service_accounts/{service_account_id}` | `ServiceAccountRemoveResponse`        |

## [`client.organization().rate_limits()`](src/resources/organization/rate_limits.rs)

| Method                      | Endpoint                            | Returns                       |
| --------------------------- | ----------------------------------- | ----------------------------- |
| `list(RateLimitListParams)` | `GET /v1/organizations/rate_limits` | `Page<OrganizationRateLimit>` |

## [`client.organization().compliance_settings()`](src/resources/organization/compliance_settings.rs)

| Method                                      | Endpoint                                     | Returns                          |
| ------------------------------------------- | -------------------------------------------- | -------------------------------- |
| `retrieve(ComplianceSettingRetrieveParams)` | `GET /v1/organizations/compliance_settings`  | `OrganizationComplianceSettings` |
| `update(ComplianceSettingUpdateParams)`     | `POST /v1/organizations/compliance_settings` | `OrganizationComplianceSettings` |

## [`client.organization().analytics().summaries()`](src/resources/organization/analytics/summaries.rs)

| Method                    | Endpoint                                    | Returns                                   |
| ------------------------- | ------------------------------------------- | ----------------------------------------- |
| `list(SummaryListParams)` | `GET /v1/organizations/analytics/summaries` | `Page<AnalyticsSingleDayActivitySummary>` |

## [`client.organization().analytics().users()`](src/resources/organization/analytics/users.rs)

| Method                 | Endpoint                                | Returns                       |
| ---------------------- | --------------------------------------- | ----------------------------- |
| `list(UserListParams)` | `GET /v1/organizations/analytics/users` | `Page<AnalyticsUserActivity>` |

## [`client.organization().analytics().apps().chat().projects()`](src/resources/organization/analytics/apps/chat/projects.rs)

| Method                    | Endpoint                                             | Returns                          |
| ------------------------- | ---------------------------------------------------- | -------------------------------- |
| `list(ProjectListParams)` | `GET /v1/organizations/analytics/apps/chat/projects` | `Page<AnalyticsProjectActivity>` |

## [`client.organization().analytics().connectors()`](src/resources/organization/analytics/connectors.rs)

| Method                      | Endpoint                                     | Returns                            |
| --------------------------- | -------------------------------------------- | ---------------------------------- |
| `list(ConnectorListParams)` | `GET /v1/organizations/analytics/connectors` | `Page<AnalyticsConnectorActivity>` |

## [`client.organization().analytics().plugins()`](src/resources/organization/analytics/plugins.rs)

| Method                   | Endpoint                                  | Returns                         |
| ------------------------ | ----------------------------------------- | ------------------------------- |
| `list(PluginListParams)` | `GET /v1/organizations/analytics/plugins` | `Page<AnalyticsPluginActivity>` |

## [`client.organization().analytics().skills()`](src/resources/organization/analytics/skills.rs)

| Method                  | Endpoint                                 | Returns                        |
| ----------------------- | ---------------------------------------- | ------------------------------ |
| `list(SkillListParams)` | `GET /v1/organizations/analytics/skills` | `Page<AnalyticsSkillActivity>` |

## [`client.organization().analytics().artifacts()`](src/resources/organization/analytics/artifacts.rs)

| Method                     | Endpoint                                    | Returns                           |
| -------------------------- | ------------------------------------------- | --------------------------------- |
| `list(ArtifactListParams)` | `GET /v1/organizations/analytics/artifacts` | `Page<AnalyticsArtifactActivity>` |

## [`client.organization().spend_limits().effective()`](src/resources/organization/spend_limits/effective.rs)

| Method                      | Endpoint                                       | Returns              |
| --------------------------- | ---------------------------------------------- | -------------------- |
| `list(EffectiveListParams)` | `GET /v1/organizations/spend_limits/effective` | `Page<SpendSummary>` |

## [`client.organization().spend_limits().increase_requests()`](src/resources/organization/spend_limits/increase_requests.rs)

| Method                                    | Endpoint                                                                                         | Returns                           |
| ----------------------------------------- | ------------------------------------------------------------------------------------------------ | --------------------------------- |
| `retrieve(IncreaseRequestRetrieveParams)` | `GET /v1/organizations/spend_limit_increase_requests/{spend_limit_increase_request_id}`          | `SpendLimitIncreaseRequest`       |
| `list(IncreaseRequestListParams)`         | `GET /v1/organizations/spend_limit_increase_requests`                                            | `Page<SpendLimitIncreaseRequest>` |
| `approve(IncreaseRequestApproveParams)`   | `POST /v1/organizations/spend_limit_increase_requests/{spend_limit_increase_request_id}/approve` | `IncreaseRequestApproveResponse`  |
| `deny(IncreaseRequestDenyParams)`         | `POST /v1/organizations/spend_limit_increase_requests/{spend_limit_increase_request_id}/deny`    | `SpendLimitIncreaseRequest`       |

## [`client.organization().rbac_groups()`](src/resources/organization/rbac_groups/mod.rs)

| Method                              | Endpoint                                               | Returns            |
| ----------------------------------- | ------------------------------------------------------ | ------------------ |
| `create(RbacGroupCreateParams)`     | `POST /v1/organizations/rbac_groups`                   | `RbacGroup`        |
| `retrieve(RbacGroupRetrieveParams)` | `GET /v1/organizations/rbac_groups/{rbac_group_id}`    | `RbacGroup`        |
| `update(RbacGroupUpdateParams)`     | `POST /v1/organizations/rbac_groups/{rbac_group_id}`   | `RbacGroup`        |
| `list(RbacGroupListParams)`         | `GET /v1/organizations/rbac_groups`                    | `Page<RbacGroup>`  |
| `delete(RbacGroupDeleteParams)`     | `DELETE /v1/organizations/rbac_groups/{rbac_group_id}` | `DeletedRbacGroup` |

## [`client.organization().rbac_groups().members()`](src/resources/organization/rbac_groups/members.rs)

| Method                       | Endpoint                                                                 | Returns                  |
| ---------------------------- | ------------------------------------------------------------------------ | ------------------------ |
| `list(MemberListParams)`     | `GET /v1/organizations/rbac_groups/{rbac_group_id}/members`              | `Page<RbacGroupMember>`  |
| `add(MemberAddParams)`       | `POST /v1/organizations/rbac_groups/{rbac_group_id}/members`             | `RbacGroupMember`        |
| `remove(MemberRemoveParams)` | `DELETE /v1/organizations/rbac_groups/{rbac_group_id}/members/{user_id}` | `DeletedRbacGroupMember` |

## [`client.organization().rbac_roles()`](src/resources/organization/rbac_roles/mod.rs)

| Method                             | Endpoint                                          | Returns          |
| ---------------------------------- | ------------------------------------------------- | ---------------- |
| `retrieve(RbacRoleRetrieveParams)` | `GET /v1/organizations/rbac_roles/{rbac_role_id}` | `RbacRole`       |
| `list(RbacRoleListParams)`         | `GET /v1/organizations/rbac_roles`                | `Page<RbacRole>` |

## [`client.organization().rbac_roles().permissions()`](src/resources/organization/rbac_roles/permissions.rs)

| Method                       | Endpoint                                                      | Returns                    |
| ---------------------------- | ------------------------------------------------------------- | -------------------------- |
| `list(PermissionListParams)` | `GET /v1/organizations/rbac_roles/{rbac_role_id}/permissions` | `Page<RbacRolePermission>` |

## [`client.organization().plugins()`](src/resources/organization/plugins/mod.rs)

| Method                           | Endpoint                                       | Returns         |
| -------------------------------- | ---------------------------------------------- | --------------- |
| `create(PluginCreateParams)`     | `POST /v1/organizations/plugins`               | `Plugin`        |
| `retrieve(PluginRetrieveParams)` | `GET /v1/organizations/plugins/{plugin_id}`    | `Plugin`        |
| `update(PluginUpdateParams)`     | `POST /v1/organizations/plugins/{plugin_id}`   | `Plugin`        |
| `list(PluginListParams)`         | `GET /v1/organizations/plugins`                | `Page<Plugin>`  |
| `delete(PluginDeleteParams)`     | `DELETE /v1/organizations/plugins/{plugin_id}` | `DeletedPlugin` |

## [`client.organization().plugins().versions()`](src/resources/organization/plugins/versions.rs)

| Method                            | Endpoint                                                               | Returns               |
| --------------------------------- | ---------------------------------------------------------------------- | --------------------- |
| `create(VersionCreateParams)`     | `POST /v1/organizations/plugins/{plugin_id}/versions`                  | `PluginVersion`       |
| `retrieve(VersionRetrieveParams)` | `GET /v1/organizations/plugins/{plugin_id}/versions/{version}`         | `PluginVersion`       |
| `list(VersionListParams)`         | `GET /v1/organizations/plugins/{plugin_id}/versions`                   | `Page<PluginVersion>` |
| `download(VersionDownloadParams)` | `GET /v1/organizations/plugins/{plugin_id}/versions/{version}/content` | `ByteStream`          |

## [`client.organization().plugins().installation_settings()`](src/resources/organization/plugins/installation_settings.rs)

| Method                                    | Endpoint                                                                      | Returns                            |
| ----------------------------------------- | ----------------------------------------------------------------------------- | ---------------------------------- |
| `update(InstallationSettingUpdateParams)` | `POST /v1/organizations/plugins/{plugin_id}/installation_settings/{target}`   | `PluginInstallationSetting`        |
| `list(InstallationSettingListParams)`     | `GET /v1/organizations/plugins/{plugin_id}/installation_settings`             | `Page<PluginInstallationSetting>`  |
| `remove(InstallationSettingRemoveParams)` | `DELETE /v1/organizations/plugins/{plugin_id}/installation_settings/{target}` | `DeletedPluginInstallationSetting` |

## [`client.organization().plugins().shares()`](src/resources/organization/plugins/shares.rs)

| Method                  | Endpoint                                           | Returns             |
| ----------------------- | -------------------------------------------------- | ------------------- |
| `list(ShareListParams)` | `GET /v1/organizations/plugins/{plugin_id}/shares` | `Page<PluginShare>` |

## [`client.organization().plugin_marketplaces()`](src/resources/organization/plugin_marketplaces.rs)

| Method                                                           | Endpoint                                                         | Returns                             |
| ---------------------------------------------------------------- | ---------------------------------------------------------------- | ----------------------------------- |
| `retrieve(PluginMarketplaceRetrieveParams)`                      | `GET /v1/organizations/plugin_marketplaces/{marketplace_id}`     | `PluginMarketplace`                 |
| `update(PluginMarketplaceUpdateParams)`                          | `POST /v1/organizations/plugin_marketplaces/{marketplace_id}`    | `PluginMarketplace`                 |
| `list(PluginMarketplaceListParams)`                              | `GET /v1/organizations/plugin_marketplaces`                      | `Page<PluginMarketplace>`           |
| `validate_archive(PluginMarketplaceValidateArchiveParams)`       | `POST /v1/organizations/plugin_marketplaces/validate_archive`    | `PluginMarketplaceValidationReport` |
| `validate_repository(PluginMarketplaceValidateRepositoryParams)` | `POST /v1/organizations/plugin_marketplaces/validate_repository` | `PluginMarketplaceValidationReport` |

## [`client.organization().telemetry_destinations()`](src/resources/organization/telemetry_destinations/mod.rs)

| Method                                         | Endpoint                                                              | Returns                            |
| ---------------------------------------------- | --------------------------------------------------------------------- | ---------------------------------- |
| `create(TelemetryDestinationCreateParams)`     | `POST /v1/organizations/telemetry_destinations`                       | `TelemetryDestination`             |
| `retrieve(TelemetryDestinationRetrieveParams)` | `GET /v1/organizations/telemetry_destinations/{destination_id}`       | `TelemetryDestination`             |
| `update(TelemetryDestinationUpdateParams)`     | `POST /v1/organizations/telemetry_destinations/{destination_id}`      | `TelemetryDestination`             |
| `list(TelemetryDestinationListParams)`         | `GET /v1/organizations/telemetry_destinations`                        | `Page<TelemetryDestination>`       |
| `delete(TelemetryDestinationDeleteParams)`     | `DELETE /v1/organizations/telemetry_destinations/{destination_id}`    | `DeletedTelemetryDestination`      |
| `test(TelemetryDestinationTestParams)`         | `POST /v1/organizations/telemetry_destinations/{destination_id}/test` | `TelemetryDestinationTestResponse` |

## [`client.organization().telemetry_destinations().workspaces()`](src/resources/organization/telemetry_destinations/workspaces.rs)

| Method                          | Endpoint                                                                                     | Returns                                |
| ------------------------------- | -------------------------------------------------------------------------------------------- | -------------------------------------- |
| `list(WorkspaceListParams)`     | `GET /v1/organizations/telemetry_destinations/{destination_id}/workspaces`                   | `Page<TelemetryDestinationWorkspace>`  |
| `add(WorkspaceAddParams)`       | `POST /v1/organizations/telemetry_destinations/{destination_id}/workspaces/{workspace_id}`   | `TelemetryDestinationWorkspace`        |
| `remove(WorkspaceRemoveParams)` | `DELETE /v1/organizations/telemetry_destinations/{destination_id}/workspaces/{workspace_id}` | `DeletedTelemetryDestinationWorkspace` |
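
Placeholders such as `{destination_id}` and `{workspace_id}` each fill one path segment. A minimal sketch of that substitution, assuming values are percent-encoded per RFC 3986. `render_path` and `encode_segment` are hypothetical helpers, not part of the client.

```rust
/// Hypothetical helper: percent-encodes everything except RFC 3986 unreserved bytes.
fn encode_segment(raw: &str) -> String {
    let mut out = String::with_capacity(raw.len());
    for byte in raw.bytes() {
        match byte {
            b'A'..=b'Z' | b'a'..=b'z' | b'0'..=b'9' | b'-' | b'.' | b'_' | b'~' => {
                out.push(char::from(byte))
            }
            _ => out.push_str(&format!("%{byte:02X}")),
        }
    }
    out
}

/// Hypothetical helper: fills each `{name}` segment of an endpoint template.
fn render_path(template: &str, params: &[(&str, &str)]) -> Result<String, String> {
    let mut segments = Vec::new();
    for segment in template.split('/') {
        match segment.strip_prefix('{').and_then(|s| s.strip_suffix('}')) {
            Some(name) => {
                let (_, value) = params
                    .iter()
                    .find(|(key, _)| *key == name)
                    .ok_or_else(|| format!("missing path parameter: {name}"))?;
                // Empty and dot segments would change which route the path points at.
                if matches!(*value, "" | "." | "..") {
                    return Err(format!("invalid path parameter: {name}"));
                }
                segments.push(encode_segment(value));
            }
            None => segments.push(segment.to_string()),
        }
    }
    Ok(segments.join("/"))
}
```

Encoding each value separately keeps a `/` inside an ID from adding a path segment.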

## [`client.organization().academy().enrollments()`](src/resources/organization/academy/enrollments.rs)

| Method                       | Endpoint                                    | Returns                   |
| ---------------------------- | ------------------------------------------- | ------------------------- |
| `list(EnrollmentListParams)` | `GET /v1/organizations/academy/enrollments` | `Page<AcademyEnrollment>` |

## [`client.beta().models()`](src/resources/beta/models.rs)

| Method                          | Endpoint                    | Returns               |
| ------------------------------- | --------------------------- | --------------------- |
| `retrieve(ModelRetrieveParams)` | `GET /v1/models/{model_id}` | `BetaModelInfo`       |
| `list(ModelListParams)`         | `GET /v1/models`            | `Page<BetaModelInfo>` |
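
`list` methods return a `Page<T>`. A minimal synchronous sketch of walking every page, assuming cursor-based pagination. `SketchPage`, its fields, and `collect_all` are hypothetical stand-ins; the real `Page<T>` may have a different shape or its own iteration helpers.

```rust
/// Hypothetical stand-in for `Page<T>`; the field names are assumptions.
struct SketchPage<T> {
    data: Vec<T>,
    next_cursor: Option<String>,
}

/// Calls `fetch` repeatedly, passing each page's cursor to the next call,
/// until a page arrives with no cursor. Stops at the first error.
fn collect_all<T, E>(
    mut fetch: impl FnMut(Option<&str>) -> Result<SketchPage<T>, E>,
) -> Result<Vec<T>, E> {
    let mut items = Vec::new();
    let mut cursor: Option<String> = None;
    loop {
        let page = fetch(cursor.as_deref())?;
        items.extend(page.data);
        match page.next_cursor {
            Some(next) => cursor = Some(next),
            None => return Ok(items),
        }
    }
}
```

This buffers the whole listing; for large collections, handle each page inside the loop instead.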

## [`client.beta().messages()`](src/resources/beta/messages/mod.rs)

| Method                                   | Endpoint                         | Returns                               |
| ---------------------------------------- | -------------------------------- | ------------------------------------- |
| `create(MessageCreateParams)`            | `POST /v1/messages`              | `BetaMessage`                         |
| `create_stream(MessageCreateParams)`     | `POST /v1/messages`              | `EventStream<BetaMessageStreamEvent>` |
| `count_tokens(MessageCountTokensParams)` | `POST /v1/messages/count_tokens` | `BetaMessageTokensCount`              |
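
`create` and `create_stream` share an endpoint and differ in what they return. A minimal sketch of the framing an `EventStream` would decode, assuming the response uses server-sent events. `SseEvent` and `parse_sse` are hypothetical; the sketch handles only the `event` and `data` fields of a body already in memory.

```rust
/// Hypothetical raw frame, before `data` is deserialized into a typed event.
#[derive(Debug, PartialEq)]
struct SseEvent {
    event: String,
    data: String,
}

/// Splits a server-sent events body (LF or CRLF line endings) into frames.
fn parse_sse(body: &str) -> Vec<SseEvent> {
    let mut events = Vec::new();
    let mut event = String::new();
    let mut data: Vec<&str> = Vec::new();
    for line in body.lines() {
        if line.is_empty() {
            // A blank line ends the frame; frames with no data lines are dropped.
            let name = std::mem::take(&mut event);
            if !data.is_empty() {
                events.push(SseEvent {
                    event: if name.is_empty() { "message".to_string() } else { name },
                    data: data.join("\n"),
                });
                data.clear();
            }
            continue;
        }
        let (field, value) = line.split_once(':').unwrap_or((line, ""));
        // One optional space after the colon is not part of the value.
        let value = value.strip_prefix(' ').unwrap_or(value);
        match field {
            "event" => event = value.to_string(),
            "data" => data.push(value),
            // Comment lines (empty field name) and other fields are ignored here.
            _ => {}
        }
    }
    events
}
```

A trailing frame with no closing blank line is discarded, so a truncated response never yields half an event.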

## [`client.beta().messages().batches()`](src/resources/beta/messages/batches.rs)

| Method                          | Endpoint                                              | Returns                                           |
| ------------------------------- | ----------------------------------------------------- | ------------------------------------------------- |
| `create(BatchCreateParams)`     | `POST /v1/messages/batches`                           | `BetaMessageBatch`                                |
| `retrieve(BatchRetrieveParams)` | `GET /v1/messages/batches/{message_batch_id}`         | `BetaMessageBatch`                                |
| `list(BatchListParams)`         | `GET /v1/messages/batches`                            | `Page<BetaMessageBatch>`                          |
| `delete(BatchDeleteParams)`     | `DELETE /v1/messages/batches/{message_batch_id}`      | `BetaDeletedMessageBatch`                         |
| `cancel(BatchCancelParams)`     | `POST /v1/messages/batches/{message_batch_id}/cancel` | `BetaMessageBatch`                                |
| `results(BatchResultsParams)`   | `GET /v1/messages/batches/{message_batch_id}/results` | `JsonlStream<BetaMessageBatchIndividualResponse>` |
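
`results` returns a `JsonlStream`: one JSON record per line. Network chunks need not end on a line boundary, so a decoder has to buffer partial lines. A minimal sketch of that step; `JsonlSplitter` is hypothetical and JSON deserialization is left out.

```rust
/// Hypothetical incremental splitter for newline-delimited JSON.
#[derive(Default)]
struct JsonlSplitter {
    buffer: Vec<u8>,
}

impl JsonlSplitter {
    /// Appends a chunk and returns every record it completed, without line endings.
    fn push(&mut self, chunk: &[u8]) -> Vec<Vec<u8>> {
        self.buffer.extend_from_slice(chunk);
        let mut records = Vec::new();
        while let Some(pos) = self.buffer.iter().position(|&b| b == b'\n') {
            let mut line: Vec<u8> = self.buffer.drain(..=pos).collect();
            line.pop(); // drop the '\n'
            if line.last() == Some(&b'\r') {
                line.pop();
            }
            // Skip blank lines.
            if !line.is_empty() {
                records.push(line);
            }
        }
        records
    }

    /// Returns the final record if the body did not end with a newline.
    fn finish(self) -> Option<Vec<u8>> {
        if self.buffer.is_empty() {
            None
        } else {
            Some(self.buffer)
        }
    }
}
```

Splitting on bytes rather than `&str` keeps a multi-byte UTF-8 character intact when a chunk boundary falls inside it.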

## [`client.beta().agents()`](src/resources/beta/agents/mod.rs)

| Method                          | Endpoint                             | Returns                        |
| ------------------------------- | ------------------------------------ | ------------------------------ |
| `create(AgentCreateParams)`     | `POST /v1/agents`                    | `BetaManagedAgentsAgent`       |
| `retrieve(AgentRetrieveParams)` | `GET /v1/agents/{agent_id}`          | `BetaManagedAgentsAgent`       |
| `update(AgentUpdateParams)`     | `POST /v1/agents/{agent_id}`         | `BetaManagedAgentsAgent`       |
| `list(AgentListParams)`         | `GET /v1/agents`                     | `Page<BetaManagedAgentsAgent>` |
| `archive(AgentArchiveParams)`   | `POST /v1/agents/{agent_id}/archive` | `BetaManagedAgentsAgent`       |

## [`client.beta().agents().versions()`](src/resources/beta/agents/versions.rs)

| Method                    | Endpoint                             | Returns                        |
| ------------------------- | ------------------------------------ | ------------------------------ |
| `list(VersionListParams)` | `GET /v1/agents/{agent_id}/versions` | `Page<BetaManagedAgentsAgent>` |

## [`client.beta().environments()`](src/resources/beta/environments/mod.rs)

| Method                                | Endpoint                                         | Returns                         |
| ------------------------------------- | ------------------------------------------------ | ------------------------------- |
| `create(EnvironmentCreateParams)`     | `POST /v1/environments`                          | `BetaEnvironment`               |
| `retrieve(EnvironmentRetrieveParams)` | `GET /v1/environments/{environment_id}`          | `BetaEnvironment`               |
| `update(EnvironmentUpdateParams)`     | `POST /v1/environments/{environment_id}`         | `BetaEnvironment`               |
| `list(EnvironmentListParams)`         | `GET /v1/environments`                           | `Page<BetaEnvironment>`         |
| `delete(EnvironmentDeleteParams)`     | `DELETE /v1/environments/{environment_id}`       | `BetaEnvironmentDeleteResponse` |
| `archive(EnvironmentArchiveParams)`   | `POST /v1/environments/{environment_id}/archive` | `BetaEnvironment`               |

## [`client.beta().environments().work()`](src/resources/beta/environments/work.rs)

| Method                           | Endpoint                                                          | Returns                               |
| -------------------------------- | ----------------------------------------------------------------- | ------------------------------------- |
| `retrieve(WorkRetrieveParams)`   | `GET /v1/environments/{environment_id}/work/{work_id}`            | `BetaSelfHostedWork`                  |
| `update(WorkUpdateParams)`       | `POST /v1/environments/{environment_id}/work/{work_id}`           | `BetaSelfHostedWork`                  |
| `list(WorkListParams)`           | `GET /v1/environments/{environment_id}/work`                      | `Page<BetaSelfHostedWork>`            |
| `ack(WorkAckParams)`             | `POST /v1/environments/{environment_id}/work/{work_id}/ack`       | `BetaSelfHostedWork`                  |
| `heartbeat(WorkHeartbeatParams)` | `POST /v1/environments/{environment_id}/work/{work_id}/heartbeat` | `BetaSelfHostedWorkHeartbeatResponse` |
| `poll(WorkPollParams)`           | `GET /v1/environments/{environment_id}/work/poll`                 | `Option<BetaSelfHostedWork>`          |
| `stats(WorkStatsParams)`         | `GET /v1/environments/{environment_id}/work/stats`                | `BetaSelfHostedWorkQueueStats`        |
| `stop(WorkStopParams)`           | `POST /v1/environments/{environment_id}/work/{work_id}/stop`      | `BetaSelfHostedWork`                  |
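
One way these calls could fit together in a worker, as a synchronous sketch. `poll` yields `None` when the queue is empty, and the order is `poll`, `ack`, `heartbeat` while busy, then `stop` on exit. `WorkQueue`, `FakeQueue`, and `drain` are hypothetical.

```rust
use std::collections::VecDeque;
use std::convert::Infallible;

/// Hypothetical trait mirroring four of the methods; work items are reduced to IDs.
trait WorkQueue {
    type Error;
    fn poll(&mut self) -> Result<Option<String>, Self::Error>;
    fn ack(&mut self, work_id: &str) -> Result<(), Self::Error>;
    fn heartbeat(&mut self, work_id: &str) -> Result<(), Self::Error>;
    fn stop(&mut self, work_id: &str) -> Result<(), Self::Error>;
}

/// Handles items until `poll` returns `None` and reports how many were handled.
/// `step` does one slice of work and returns `true` once the item is finished.
fn drain<Q: WorkQueue>(
    queue: &mut Q,
    mut step: impl FnMut(&str) -> bool,
) -> Result<usize, Q::Error> {
    let mut handled = 0;
    while let Some(work_id) = queue.poll()? {
        // Ack first, heartbeat between slices, stop at the end.
        queue.ack(&work_id)?;
        while !step(&work_id) {
            queue.heartbeat(&work_id)?;
        }
        queue.stop(&work_id)?;
        handled += 1;
    }
    Ok(handled)
}

/// Hypothetical in-memory queue that records each call except `poll`.
#[derive(Default)]
struct FakeQueue {
    pending: VecDeque<String>,
    log: Vec<String>,
}

impl WorkQueue for FakeQueue {
    type Error = Infallible;
    fn poll(&mut self) -> Result<Option<String>, Infallible> {
        Ok(self.pending.pop_front())
    }
    fn ack(&mut self, work_id: &str) -> Result<(), Infallible> {
        self.log.push(format!("ack {work_id}"));
        Ok(())
    }
    fn heartbeat(&mut self, work_id: &str) -> Result<(), Infallible> {
        self.log.push(format!("heartbeat {work_id}"));
        Ok(())
    }
    fn stop(&mut self, work_id: &str) -> Result<(), Infallible> {
        self.log.push(format!("stop {work_id}"));
        Ok(())
    }
}
```

A long-running worker would wait and poll again on `None` rather than exit.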

## [`client.beta().sessions()`](src/resources/beta/sessions/mod.rs)

| Method                            | Endpoint                                 | Returns                           |
| --------------------------------- | ---------------------------------------- | --------------------------------- |
| `create(SessionCreateParams)`     | `POST /v1/sessions`                      | `BetaManagedAgentsSession`        |
| `retrieve(SessionRetrieveParams)` | `GET /v1/sessions/{session_id}`          | `BetaManagedAgentsSession`        |
| `update(SessionUpdateParams)`     | `POST /v1/sessions/{session_id}`         | `BetaManagedAgentsSession`        |
| `list(SessionListParams)`         | `GET /v1/sessions`                       | `Page<BetaManagedAgentsSession>`  |
| `delete(SessionDeleteParams)`     | `DELETE /v1/sessions/{session_id}`       | `BetaManagedAgentsDeletedSession` |
| `archive(SessionArchiveParams)`   | `POST /v1/sessions/{session_id}/archive` | `BetaManagedAgentsSession`        |

## [`client.beta().sessions().events()`](src/resources/beta/sessions/events.rs)

| Method                      | Endpoint                                      | Returns                                             |
| --------------------------- | --------------------------------------------- | --------------------------------------------------- |
| `list(EventListParams)`     | `GET /v1/sessions/{session_id}/events`        | `Page<BetaManagedAgentsSessionEvent>`               |
| `send(EventSendParams)`     | `POST /v1/sessions/{session_id}/events`       | `BetaManagedAgentsSendSessionEvents`                |
| `stream(EventStreamParams)` | `GET /v1/sessions/{session_id}/events/stream` | `EventStream<BetaManagedAgentsStreamSessionEvents>` |
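
A consumer that reconnects may want both the history from `list` and live events from `stream`. A minimal sketch of merging the two, with both sources mapped to one type and matched by ID; a streamed event may have no ID. `SketchEvent` and `merge_events` are hypothetical.

```rust
use std::collections::HashSet;

/// Hypothetical common shape for listed and streamed events; a streamed event may have no `id`.
#[derive(Debug, PartialEq)]
struct SketchEvent {
    id: Option<String>,
    kind: String,
}

/// Returns history followed by live events, keeping the first copy of each ID.
fn merge_events(
    history: Vec<SketchEvent>,
    live: impl IntoIterator<Item = SketchEvent>,
) -> Vec<SketchEvent> {
    let mut seen = HashSet::new();
    history
        .into_iter()
        .chain(live)
        // `insert` returns false for an ID that was already seen.
        .filter(|event| match &event.id {
            Some(id) => seen.insert(id.clone()),
            None => true,
        })
        .collect()
}
```

Opening the stream before listing makes the two sources overlap rather than leave a gap, and the ID check removes the overlap.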

## [`client.beta().sessions().resources()`](src/resources/beta/sessions/resources.rs)

| Method                             | Endpoint                                                   | Returns                                  |
| ---------------------------------- | ---------------------------------------------------------- | ---------------------------------------- |
| `retrieve(ResourceRetrieveParams)` | `GET /v1/sessions/{session_id}/resources/{resource_id}`    | `BetaManagedAgentsGetSessionResource`    |
| `update(ResourceUpdateParams)`     | `POST /v1/sessions/{session_id}/resources/{resource_id}`   | `BetaManagedAgentsUpdateSessionResource` |
| `list(ResourceListParams)`         | `GET /v1/sessions/{session_id}/resources`                  | `Page<BetaManagedAgentsSessionResource>` |
| `delete(ResourceDeleteParams)`     | `DELETE /v1/sessions/{session_id}/resources/{resource_id}` | `BetaManagedAgentsDeleteSessionResource` |
| `add(ResourceAddParams)`           | `POST /v1/sessions/{session_id}/resources`                 | `BetaManagedAgentsFileResource`          |

## [`client.beta().sessions().threads()`](src/resources/beta/sessions/threads/mod.rs)

| Method                           | Endpoint                                                     | Returns                                |
| -------------------------------- | ------------------------------------------------------------ | -------------------------------------- |
| `retrieve(ThreadRetrieveParams)` | `GET /v1/sessions/{session_id}/threads/{thread_id}`          | `BetaManagedAgentsSessionThread`       |
| `list(ThreadListParams)`         | `GET /v1/sessions/{session_id}/threads`                      | `Page<BetaManagedAgentsSessionThread>` |
| `archive(ThreadArchiveParams)`   | `POST /v1/sessions/{session_id}/threads/{thread_id}/archive` | `BetaManagedAgentsSessionThread`       |

## [`client.beta().sessions().threads().events()`](src/resources/beta/sessions/threads/events.rs)

| Method                      | Endpoint                                                   | Returns                                                   |
| --------------------------- | ---------------------------------------------------------- | --------------------------------------------------------- |
| `list(EventListParams)`     | `GET /v1/sessions/{session_id}/threads/{thread_id}/events` | `Page<BetaManagedAgentsSessionEvent>`                     |
| `stream(EventStreamParams)` | `GET /v1/sessions/{session_id}/threads/{thread_id}/stream` | `EventStream<BetaManagedAgentsStreamSessionThreadEvents>` |

## [`client.beta().deployments()`](src/resources/beta/deployments.rs)

| Method                               | Endpoint                                       | Returns                             |
| ------------------------------------ | ---------------------------------------------- | ----------------------------------- |
| `create(DeploymentCreateParams)`     | `POST /v1/deployments`                         | `BetaManagedAgentsDeployment`       |
| `retrieve(DeploymentRetrieveParams)` | `GET /v1/deployments/{deployment_id}`          | `BetaManagedAgentsDeployment`       |
| `update(DeploymentUpdateParams)`     | `POST /v1/deployments/{deployment_id}`         | `BetaManagedAgentsDeployment`       |
| `list(DeploymentListParams)`         | `GET /v1/deployments`                          | `Page<BetaManagedAgentsDeployment>` |
| `archive(DeploymentArchiveParams)`   | `POST /v1/deployments/{deployment_id}/archive` | `BetaManagedAgentsDeployment`       |
| `pause(DeploymentPauseParams)`       | `POST /v1/deployments/{deployment_id}/pause`   | `BetaManagedAgentsDeployment`       |
| `run(DeploymentRunParams)`           | `POST /v1/deployments/{deployment_id}/run`     | `BetaManagedAgentsDeploymentRun`    |
| `unpause(DeploymentUnpauseParams)`   | `POST /v1/deployments/{deployment_id}/unpause` | `BetaManagedAgentsDeployment`       |

## [`client.beta().deployment_runs()`](src/resources/beta/deployment_runs.rs)

| Method                                  | Endpoint                                      | Returns                                |
| --------------------------------------- | --------------------------------------------- | -------------------------------------- |
| `retrieve(DeploymentRunRetrieveParams)` | `GET /v1/deployment_runs/{deployment_run_id}` | `BetaManagedAgentsDeploymentRun`       |
| `list(DeploymentRunListParams)`         | `GET /v1/deployment_runs`                     | `Page<BetaManagedAgentsDeploymentRun>` |

## [`client.beta().vaults()`](src/resources/beta/vaults/mod.rs)

| Method                          | Endpoint                             | Returns                         |
| ------------------------------- | ------------------------------------ | ------------------------------- |
| `create(VaultCreateParams)`     | `POST /v1/vaults`                    | `BetaManagedAgentsVault`        |
| `retrieve(VaultRetrieveParams)` | `GET /v1/vaults/{vault_id}`          | `BetaManagedAgentsVault`        |
| `update(VaultUpdateParams)`     | `POST /v1/vaults/{vault_id}`         | `BetaManagedAgentsVault`        |
| `list(VaultListParams)`         | `GET /v1/vaults`                     | `Page<BetaManagedAgentsVault>`  |
| `delete(VaultDeleteParams)`     | `DELETE /v1/vaults/{vault_id}`       | `BetaManagedAgentsDeletedVault` |
| `archive(VaultArchiveParams)`   | `POST /v1/vaults/{vault_id}/archive` | `BetaManagedAgentsVault`        |

## [`client.beta().vaults().credentials()`](src/resources/beta/vaults/credentials.rs)

| Method                                                 | Endpoint                                                                    | Returns                                 |
| ------------------------------------------------------ | --------------------------------------------------------------------------- | --------------------------------------- |
| `create(CredentialCreateParams)`                       | `POST /v1/vaults/{vault_id}/credentials`                                    | `BetaManagedAgentsCredential`           |
| `retrieve(CredentialRetrieveParams)`                   | `GET /v1/vaults/{vault_id}/credentials/{credential_id}`                     | `BetaManagedAgentsCredential`           |
| `update(CredentialUpdateParams)`                       | `POST /v1/vaults/{vault_id}/credentials/{credential_id}`                    | `BetaManagedAgentsCredential`           |
| `list(CredentialListParams)`                           | `GET /v1/vaults/{vault_id}/credentials`                                     | `Page<BetaManagedAgentsCredential>`     |
| `delete(CredentialDeleteParams)`                       | `DELETE /v1/vaults/{vault_id}/credentials/{credential_id}`                  | `BetaManagedAgentsDeletedCredential`    |
| `archive(CredentialArchiveParams)`                     | `POST /v1/vaults/{vault_id}/credentials/{credential_id}/archive`            | `BetaManagedAgentsCredential`           |
| `mcp_oauth_validate(CredentialMcpOAuthValidateParams)` | `POST /v1/vaults/{vault_id}/credentials/{credential_id}/mcp_oauth_validate` | `BetaManagedAgentsCredentialValidation` |

## [`client.beta().memory_stores()`](src/resources/beta/memory_stores/mod.rs)

| Method                                | Endpoint                                           | Returns                               |
| ------------------------------------- | -------------------------------------------------- | ------------------------------------- |
| `create(MemoryStoreCreateParams)`     | `POST /v1/memory_stores`                           | `BetaManagedAgentsMemoryStore`        |
| `retrieve(MemoryStoreRetrieveParams)` | `GET /v1/memory_stores/{memory_store_id}`          | `BetaManagedAgentsMemoryStore`        |
| `update(MemoryStoreUpdateParams)`     | `POST /v1/memory_stores/{memory_store_id}`         | `BetaManagedAgentsMemoryStore`        |
| `list(MemoryStoreListParams)`         | `GET /v1/memory_stores`                            | `Page<BetaManagedAgentsMemoryStore>`  |
| `delete(MemoryStoreDeleteParams)`     | `DELETE /v1/memory_stores/{memory_store_id}`       | `BetaManagedAgentsDeletedMemoryStore` |
| `archive(MemoryStoreArchiveParams)`   | `POST /v1/memory_stores/{memory_store_id}/archive` | `BetaManagedAgentsMemoryStore`        |

## [`client.beta().memory_stores().memories()`](src/resources/beta/memory_stores/memories.rs)

| Method                           | Endpoint                                                          | Returns                                 |
| -------------------------------- | ----------------------------------------------------------------- | --------------------------------------- |
| `create(MemoryCreateParams)`     | `POST /v1/memory_stores/{memory_store_id}/memories`               | `BetaManagedAgentsMemory`               |
| `retrieve(MemoryRetrieveParams)` | `GET /v1/memory_stores/{memory_store_id}/memories/{memory_id}`    | `BetaManagedAgentsMemory`               |
| `update(MemoryUpdateParams)`     | `POST /v1/memory_stores/{memory_store_id}/memories/{memory_id}`   | `BetaManagedAgentsMemory`               |
| `list(MemoryListParams)`         | `GET /v1/memory_stores/{memory_store_id}/memories`                | `Page<BetaManagedAgentsMemoryListItem>` |
| `delete(MemoryDeleteParams)`     | `DELETE /v1/memory_stores/{memory_store_id}/memories/{memory_id}` | `BetaManagedAgentsDeletedMemory`        |

## [`client.beta().memory_stores().memory_versions()`](src/resources/beta/memory_stores/memory_versions.rs)

| Method                                  | Endpoint                                                                              | Returns                                |
| --------------------------------------- | ------------------------------------------------------------------------------------- | -------------------------------------- |
| `retrieve(MemoryVersionRetrieveParams)` | `GET /v1/memory_stores/{memory_store_id}/memory_versions/{memory_version_id}`         | `BetaManagedAgentsMemoryVersion`       |
| `list(MemoryVersionListParams)`         | `GET /v1/memory_stores/{memory_store_id}/memory_versions`                             | `Page<BetaManagedAgentsMemoryVersion>` |
| `redact(MemoryVersionRedactParams)`     | `POST /v1/memory_stores/{memory_store_id}/memory_versions/{memory_version_id}/redact` | `BetaManagedAgentsMemoryVersion`       |

## [`client.beta().files()`](src/resources/beta/files.rs)

| Method                                          | Endpoint                          | Returns                  |
| ----------------------------------------------- | --------------------------------- | ------------------------ |
| `list(FileListParams)`                          | `GET /v1/files`                   | `Page<BetaFileMetadata>` |
| `delete(FileDeleteParams)`                      | `DELETE /v1/files/{file_id}`      | `BetaDeletedFile`        |
| `download(FileDownloadParams)`                  | `GET /v1/files/{file_id}/content` | `ByteStream`             |
| `retrieve_metadata(FileRetrieveMetadataParams)` | `GET /v1/files/{file_id}`         | `BetaFileMetadata`       |
| `upload(FileUploadParams)`                      | `POST /v1/files`                  | `BetaFileMetadata`       |

## [`client.beta().skills()`](src/resources/beta/skills/mod.rs)

| Method                          | Endpoint                       | Returns            |
| ------------------------------- | ------------------------------ | ------------------ |
| `create(SkillCreateParams)`     | `POST /v1/skills`              | `BetaSkill`        |
| `retrieve(SkillRetrieveParams)` | `GET /v1/skills/{skill_id}`    | `BetaSkill`        |
| `list(SkillListParams)`         | `GET /v1/skills`               | `Page<BetaSkill>`  |
| `delete(SkillDeleteParams)`     | `DELETE /v1/skills/{skill_id}` | `BetaDeletedSkill` |

## [`client.beta().skills().versions()`](src/resources/beta/skills/versions.rs)

| Method                            | Endpoint                                               | Returns                   |
| --------------------------------- | ------------------------------------------------------ | ------------------------- |
| `create(VersionCreateParams)`     | `POST /v1/skills/{skill_id}/versions`                  | `BetaSkillVersion`        |
| `retrieve(VersionRetrieveParams)` | `GET /v1/skills/{skill_id}/versions/{version}`         | `BetaSkillVersion`        |
| `list(VersionListParams)`         | `GET /v1/skills/{skill_id}/versions`                   | `Page<BetaSkillVersion>`  |
| `delete(VersionDeleteParams)`     | `DELETE /v1/skills/{skill_id}/versions/{version}`      | `BetaDeletedSkillVersion` |
| `download(VersionDownloadParams)` | `GET /v1/skills/{skill_id}/versions/{version}/content` | `ByteStream`              |

## [`client.beta().webhooks()`](src/resources/beta/webhooks.rs)

| Method                               | Endpoint | Returns            |
| ------------------------------------ | -------- | ------------------ |
| `verify(payload, headers)`           | none     | `BetaWebhookEvent` |
| `unwrap(payload, headers)`           | none     | `BetaWebhookEvent` |
| `verify_signature(payload, headers)` | none     | `()`               |
| `parse_unverified(payload)`          | none     | `BetaWebhookEvent` |
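
The names suggest two steps: checking a signature and parsing the payload. A minimal sketch of running them in that order. The signature scheme and header names are not listed here, so `sign` and `parse` are caller-supplied placeholders, and `verify_then_parse`, `bytes_match`, and `WebhookError` are hypothetical.

```rust
/// Hypothetical error type.
#[derive(Debug, PartialEq)]
enum WebhookError {
    MissingSignature,
    BadSignature,
}

/// Compares equal-length slices without returning early at the first differing byte.
fn bytes_match(a: &[u8], b: &[u8]) -> bool {
    a.len() == b.len() && a.iter().zip(b).fold(0u8, |acc, (x, y)| acc | (x ^ y)) == 0
}

/// Parses `payload` only after its signature matches.
/// `sign` stands in for the real keyed signature, which this sketch does not define.
fn verify_then_parse<T>(
    payload: &[u8],
    signature: Option<&[u8]>,
    sign: impl Fn(&[u8]) -> Vec<u8>,
    parse: impl FnOnce(&[u8]) -> T,
) -> Result<T, WebhookError> {
    let signature = signature.ok_or(WebhookError::MissingSignature)?;
    // Sign the raw bytes as received; re-serialized JSON may differ byte for byte.
    if !bytes_match(&sign(payload), signature) {
        return Err(WebhookError::BadSignature);
    }
    Ok(parse(payload))
}
```

The compiler does not guarantee that a hand-written comparison stays constant-time, so real handlers should rely on the client's verifying methods.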

## [`client.beta().user_profiles()`](src/resources/beta/user_profiles/mod.rs)

| Method                                                        | Endpoint                                                  | Returns                        |
| ------------------------------------------------------------- | --------------------------------------------------------- | ------------------------------ |
| `create(UserProfileCreateParams)`                             | `POST /v1/user_profiles`                                  | `BetaUserProfile`              |
| `retrieve(UserProfileRetrieveParams)`                         | `GET /v1/user_profiles/{user_profile_id}`                 | `BetaUserProfile`              |
| `update(UserProfileUpdateParams)`                             | `POST /v1/user_profiles/{user_profile_id}`                | `BetaUserProfile`              |
| `list(UserProfileListParams)`                                 | `GET /v1/user_profiles`                                   | `Page<BetaUserProfile>`        |
| `delete(UserProfileDeleteParams)`                             | `DELETE /v1/user_profiles/{user_profile_id}`              | `BetaDeletedUserProfile`       |
| `create_enrollment_url(UserProfileCreateEnrollmentUrlParams)` | `POST /v1/user_profiles/{user_profile_id}/enrollment_url` | `BetaUserProfileEnrollmentUrl` |

## [`client.beta().user_profiles().action_urls()`](src/resources/beta/user_profiles/action_urls.rs)

| Method                          | Endpoint                                               | Returns                    |
| ------------------------------- | ------------------------------------------------------ | -------------------------- |
| `create(ActionUrlCreateParams)` | `POST /v1/user_profiles/{user_profile_id}/action_urls` | `BetaUserProfileActionUrl` |

## [`client.beta().user_profiles().eligibility_lists()`](src/resources/beta/user_profiles/eligibility_lists.rs)

| Method                                    | Endpoint                                                                | Returns                     |
| ----------------------------------------- | ----------------------------------------------------------------------- | --------------------------- |
| `retrieve(EligibilityListRetrieveParams)` | `GET /v1/user_profiles/eligibility_lists/{eligibility_list_id}`         | `BetaEligibilityList`       |
| `list(EligibilityListListParams)`         | `GET /v1/user_profiles/eligibility_lists`                               | `Page<BetaEligibilityList>` |
| `download(EligibilityListDownloadParams)` | `GET /v1/user_profiles/eligibility_lists/{eligibility_list_id}/content` | `ByteStream`                |

## [`client.beta().user_profiles().providers().google().data_controls()`](src/resources/beta/user_profiles/providers/google/data_controls.rs)

| Method                                | Endpoint                                                                  | Returns                         |
| ------------------------------------- | ------------------------------------------------------------------------- | ------------------------------- |
| `retrieve(DataControlRetrieveParams)` | `GET /v1/user_profiles/{user_profile_id}/providers/google/data_controls`  | `BetaGoogleManagedDataControls` |
| `update(DataControlUpdateParams)`     | `POST /v1/user_profiles/{user_profile_id}/providers/google/data_controls` | `BetaGoogleManagedDataControls` |

## [`client.beta().dreams()`](src/resources/beta/dreams.rs)

| Method                          | Endpoint                             | Returns           |
| ------------------------------- | ------------------------------------ | ----------------- |
| `create(DreamCreateParams)`     | `POST /v1/dreams`                    | `BetaDream`       |
| `retrieve(DreamRetrieveParams)` | `GET /v1/dreams/{dream_id}`          | `BetaDream`       |
| `list(DreamListParams)`         | `GET /v1/dreams`                     | `Page<BetaDream>` |
| `archive(DreamArchiveParams)`   | `POST /v1/dreams/{dream_id}/archive` | `BetaDream`       |
| `cancel(DreamCancelParams)`     | `POST /v1/dreams/{dream_id}/cancel`  | `BetaDream`       |

## [`client.beta().tunnels()`](src/resources/beta/tunnels/mod.rs)

| Method                                  | Endpoint                                    | Returns            |
| --------------------------------------- | ------------------------------------------- | ------------------ |
| `create(TunnelCreateParams)`            | `POST /v1/tunnels`                          | `BetaTunnel`       |
| `retrieve(TunnelRetrieveParams)`        | `GET /v1/tunnels/{tunnel_id}`               | `BetaTunnel`       |
| `list(TunnelListParams)`                | `GET /v1/tunnels`                           | `Page<BetaTunnel>` |
| `archive(TunnelArchiveParams)`          | `POST /v1/tunnels/{tunnel_id}/archive`      | `BetaTunnel`       |
| `reveal_token(TunnelRevealTokenParams)` | `POST /v1/tunnels/{tunnel_id}/reveal_token` | `BetaTunnelToken`  |
| `rotate_token(TunnelRotateTokenParams)` | `POST /v1/tunnels/{tunnel_id}/rotate_token` | `BetaTunnelToken`  |
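
`reveal_token` and `rotate_token` both return a `BetaTunnelToken`. A minimal sketch of holding the value so it stays out of debug logs, assuming the token is a string secret. `SecretToken` and `TunnelConfig` are hypothetical application-side types.

```rust
use std::fmt;

/// Hypothetical wrapper whose `Debug` output hides the token.
struct SecretToken(String);

impl SecretToken {
    /// Explicit accessor, so every use of the raw value is easy to search for.
    fn expose(&self) -> &str {
        &self.0
    }
}

impl fmt::Debug for SecretToken {
    fn fmt(&self, f: &mut fmt::Formatter<'_>) -> fmt::Result {
        f.write_str("SecretToken([redacted])")
    }
}

/// Hypothetical application state for one tunnel.
#[derive(Debug)]
struct TunnelConfig {
    tunnel_id: String,
    token: SecretToken,
}

impl TunnelConfig {
    /// Stores a freshly rotated token and returns the one it replaced.
    fn apply_rotation(&mut self, rotated: SecretToken) -> SecretToken {
        std::mem::replace(&mut self.token, rotated)
    }
}
```

Because `TunnelConfig` derives `Debug`, printing it uses the redacted form of the token.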

## [`client.beta().tunnels().certificates()`](src/resources/beta/tunnels/certificates.rs)

| Method                                | Endpoint                                                             | Returns                       |
| ------------------------------------- | -------------------------------------------------------------------- | ----------------------------- |
| `create(CertificateCreateParams)`     | `POST /v1/tunnels/{tunnel_id}/certificates`                          | `BetaTunnelCertificate`       |
| `retrieve(CertificateRetrieveParams)` | `GET /v1/tunnels/{tunnel_id}/certificates/{certificate_id}`          | `BetaTunnelCertificate`       |
| `list(CertificateListParams)`         | `GET /v1/tunnels/{tunnel_id}/certificates`                           | `Page<BetaTunnelCertificate>` |
| `archive(CertificateArchiveParams)`   | `POST /v1/tunnels/{tunnel_id}/certificates/{certificate_id}/archive` | `BetaTunnelCertificate`       |

## [`client.beta().compliance().review().cases()`](src/resources/beta/compliance/review/cases.rs)

| Method                         | Endpoint                                             | Returns                          |
| ------------------------------ | ---------------------------------------------------- | -------------------------------- |
| `retrieve(CaseRetrieveParams)` | `GET /v1/compliance/review/cases/{case_id}`          | `BetaComplianceReviewCase`       |
| `list(CaseListParams)`         | `GET /v1/compliance/review/cases`                    | `Page<BetaComplianceReviewCase>` |
| `respond(CaseRespondParams)`   | `POST /v1/compliance/review/cases/{case_id}/respond` | `BetaComplianceReviewCase`       |

## [`client.beta().compliance().review().notices()`](src/resources/beta/compliance/review/notices.rs)

| Method                   | Endpoint                            | Returns                            |
| ------------------------ | ----------------------------------- | ---------------------------------- |
| `list(NoticeListParams)` | `GET /v1/compliance/review/notices` | `Page<BetaComplianceReviewNotice>` |

## [`client.beta().compliance().review().items()`](src/resources/beta/compliance/review/items.rs)

| Method                         | Endpoint                                    | Returns                    |
| ------------------------------ | ------------------------------------------- | -------------------------- |
| `retrieve(ItemRetrieveParams)` | `GET /v1/compliance/review/items/{item_id}` | `BetaComplianceReviewItem` |

## [`client.beta().organization()`](src/resources/beta/organization/mod.rs)

| Method                                 | Endpoint                   | Returns            |
| -------------------------------------- | -------------------------- | ------------------ |
| `retrieve(OrganizationRetrieveParams)` | `GET /v1/organizations/me` | `BetaOrganization` |

## [`client.beta().organization().api_keys()`](src/resources/beta/organization/api_keys.rs)

| Method                           | Endpoint                                       | Returns            |
| -------------------------------- | ---------------------------------------------- | ------------------ |
| `retrieve(ApiKeyRetrieveParams)` | `GET /v1/organizations/api_keys/{api_key_id}`  | `BetaApiKey`       |
| `update(ApiKeyUpdateParams)`     | `POST /v1/organizations/api_keys/{api_key_id}` | `BetaApiKey`       |
| `list(ApiKeyListParams)`         | `GET /v1/organizations/api_keys`               | `Page<BetaApiKey>` |
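
Endpoints such as `/v1/organizations/api_keys/{api_key_id}` are templates with `{...}` segments. A minimal sketch of filling such a template, where each placeholder spans a whole path segment and the helper percent-encodes the values; `expand_path` and `encode_segment` are hypothetical helpers, not part of the client.

```rust
/// Hypothetical helper: percent-encodes one path segment, keeping only
/// the RFC 3986 unreserved characters as-is.
fn encode_segment(value: &str) -> String {
    let mut out = String::new();
    for b in value.bytes() {
        match b {
            b'A'..=b'Z' | b'a'..=b'z' | b'0'..=b'9' | b'-' | b'.' | b'_' | b'~' => {
                out.push(b as char)
            }
            _ => out.push_str(&format!("%{:02X}", b)),
        }
    }
    out
}

/// Hypothetical helper: replaces each `{name}` segment with its encoded value.
/// Only handles placeholders that occupy an entire segment.
fn expand_path(template: &str, params: &[(&str, &str)]) -> Result<String, String> {
    let mut segments = Vec::new();
    for segment in template.split('/') {
        match segment.strip_prefix('{').and_then(|s| s.strip_suffix('}')) {
            Some(name) => {
                let (_, value) = params
                    .iter()
                    .find(|(key, _)| *key == name)
                    .ok_or_else(|| format!("missing path parameter: {}", name))?;
                segments.push(encode_segment(value));
            }
            // Literal segments are copied unchanged.
            None => segments.push(segment.to_string()),
        }
    }
    Ok(segments.join("/"))
}
```

Encoding per segment keeps a `/` inside an ID from being read as a path separator.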

## [`client.beta().organization().external_keys()`](src/resources/beta/organization/external_keys.rs)

| Method                                | Endpoint                                                          | Returns                       |
| ------------------------------------- | ----------------------------------------------------------------- | ----------------------------- |
| `create(ExternalKeyCreateParams)`     | `POST /v1/organizations/external_keys`                            | `BetaExternalKey`             |
| `retrieve(ExternalKeyRetrieveParams)` | `GET /v1/organizations/external_keys/{external_key_id}`           | `BetaExternalKey`             |
| `update(ExternalKeyUpdateParams)`     | `POST /v1/organizations/external_keys/{external_key_id}`          | `BetaExternalKey`             |
| `list(ExternalKeyListParams)`         | `GET /v1/organizations/external_keys`                             | `Page<BetaExternalKey>`       |
| `delete(ExternalKeyDeleteParams)`     | `DELETE /v1/organizations/external_keys/{external_key_id}`        | `ExternalKeyDeleteResponse`   |
| `validate(ExternalKeyValidateParams)` | `POST /v1/organizations/external_keys/{external_key_id}/validate` | `ExternalKeyValidateResponse` |

## [`client.beta().organization().federation().issuers()`](src/resources/beta/organization/federation/issuers.rs)

| Method                           | Endpoint                                                                   | Returns                      |
| -------------------------------- | -------------------------------------------------------------------------- | ---------------------------- |
| `create(IssuerCreateParams)`     | `POST /v1/organizations/federation_issuers`                                | `BetaFederationIssuer`       |
| `retrieve(IssuerRetrieveParams)` | `GET /v1/organizations/federation_issuers/{federation_issuer_id}`          | `BetaFederationIssuer`       |
| `update(IssuerUpdateParams)`     | `POST /v1/organizations/federation_issuers/{federation_issuer_id}`         | `BetaFederationIssuer`       |
| `list(IssuerListParams)`         | `GET /v1/organizations/federation_issuers`                                 | `Page<BetaFederationIssuer>` |
| `archive(IssuerArchiveParams)`   | `POST /v1/organizations/federation_issuers/{federation_issuer_id}/archive` | `BetaFederationIssuer`       |

## [`client.beta().organization().federation().rules()`](src/resources/beta/organization/federation/rules/mod.rs)

| Method                         | Endpoint                                                               | Returns                    |
| ------------------------------ | ---------------------------------------------------------------------- | -------------------------- |
| `create(RuleCreateParams)`     | `POST /v1/organizations/federation_rules`                              | `BetaFederationRule`       |
| `retrieve(RuleRetrieveParams)` | `GET /v1/organizations/federation_rules/{federation_rule_id}`          | `BetaFederationRule`       |
| `update(RuleUpdateParams)`     | `POST /v1/organizations/federation_rules/{federation_rule_id}`         | `BetaFederationRule`       |
| `list(RuleListParams)`         | `GET /v1/organizations/federation_rules`                               | `Page<BetaFederationRule>` |
| `archive(RuleArchiveParams)`   | `POST /v1/organizations/federation_rules/{federation_rule_id}/archive` | `BetaFederationRule`       |

## [`client.beta().organization().federation().rules().workspaces()`](src/resources/beta/organization/federation/rules/workspaces.rs)

| Method                          | Endpoint                                                                                   | Returns                             |
| ------------------------------- | ------------------------------------------------------------------------------------------ | ----------------------------------- |
| `list(WorkspaceListParams)`     | `GET /v1/organizations/federation_rules/{federation_rule_id}/workspaces`                   | `Page<BetaFederationRuleWorkspace>` |
| `add(WorkspaceAddParams)`       | `POST /v1/organizations/federation_rules/{federation_rule_id}/workspaces`                  | `BetaFederationRuleWorkspace`       |
| `remove(WorkspaceRemoveParams)` | `DELETE /v1/organizations/federation_rules/{federation_rule_id}/workspaces/{workspace_id}` | `WorkspaceRemoveResponse`           |

## [`client.beta().organization().invites()`](src/resources/beta/organization/invites.rs)

| Method                           | Endpoint                                       | Returns                        |
| -------------------------------- | ---------------------------------------------- | ------------------------------ |
| `create(InviteCreateParams)`     | `POST /v1/organizations/invites`               | `BetaOrganizationInvite`       |
| `retrieve(InviteRetrieveParams)` | `GET /v1/organizations/invites/{invite_id}`    | `BetaOrganizationInvite`       |
| `list(InviteListParams)`         | `GET /v1/organizations/invites`                | `Page<BetaOrganizationInvite>` |
| `delete(InviteDeleteParams)`     | `DELETE /v1/organizations/invites/{invite_id}` | `InviteDeleteResponse`         |

## [`client.beta().organization().service_accounts()`](src/resources/beta/organization/service_accounts/mod.rs)

| Method                                   | Endpoint                                                               | Returns                    |
| ---------------------------------------- | ---------------------------------------------------------------------- | -------------------------- |
| `create(ServiceAccountCreateParams)`     | `POST /v1/organizations/service_accounts`                              | `BetaServiceAccount`       |
| `retrieve(ServiceAccountRetrieveParams)` | `GET /v1/organizations/service_accounts/{service_account_id}`          | `BetaServiceAccount`       |
| `update(ServiceAccountUpdateParams)`     | `POST /v1/organizations/service_accounts/{service_account_id}`         | `BetaServiceAccount`       |
| `list(ServiceAccountListParams)`         | `GET /v1/organizations/service_accounts`                               | `Page<BetaServiceAccount>` |
| `archive(ServiceAccountArchiveParams)`   | `POST /v1/organizations/service_accounts/{service_account_id}/archive` | `BetaServiceAccount`       |

## [`client.beta().organization().service_accounts().workspaces()`](src/resources/beta/organization/service_accounts/workspaces.rs)

| Method                          | Endpoint                                                                                   | Returns                                   |
| ------------------------------- | ------------------------------------------------------------------------------------------ | ----------------------------------------- |
| `list(WorkspaceListParams)`     | `GET /v1/organizations/service_accounts/{service_account_id}/workspaces`                   | `Page<BetaServiceAccountWorkspaceMember>` |
| `add(WorkspaceAddParams)`       | `POST /v1/organizations/service_accounts/{service_account_id}/workspaces`                  | `BetaServiceAccountWorkspaceMember`       |
| `remove(WorkspaceRemoveParams)` | `DELETE /v1/organizations/service_accounts/{service_account_id}/workspaces/{workspace_id}` | `WorkspaceRemoveResponse`                 |

## [`client.beta().organization().external_storage()`](src/resources/beta/organization/external_storage.rs)

| Method                                    | Endpoint                                                                 | Returns                      |
| ----------------------------------------- | ------------------------------------------------------------------------ | ---------------------------- |
| `create(ExternalStorageCreateParams)`     | `POST /v1/organizations/external_storage`                                | `BetaExternalStorage`        |
| `retrieve(ExternalStorageRetrieveParams)` | `GET /v1/organizations/external_storage/{external_storage_id}`           | `BetaExternalStorage`        |
| `update(ExternalStorageUpdateParams)`     | `POST /v1/organizations/external_storage/{external_storage_id}`          | `BetaExternalStorage`        |
| `list(ExternalStorageListParams)`         | `GET /v1/organizations/external_storage`                                 | `Page<BetaExternalStorage>`  |
| `delete(ExternalStorageDeleteParams)`     | `DELETE /v1/organizations/external_storage/{external_storage_id}`        | `BetaDeletedExternalStorage` |
| `activate(ExternalStorageActivateParams)` | `POST /v1/organizations/external_storage/{external_storage_id}/activate` | `BetaExternalStorage`        |

## [`client.beta().organization().providers().google().projects().data_controls()`](src/resources/beta/organization/providers/google/projects/data_controls.rs)

| Method                                | Endpoint                                                                          | Returns                                |
| ------------------------------------- | --------------------------------------------------------------------------------- | -------------------------------------- |
| `retrieve(DataControlRetrieveParams)` | `GET /v1/organizations/providers/google/projects/{project_number}/data_controls`  | `BetaGoogleManagedProjectDataControls` |
| `update(DataControlUpdateParams)`     | `POST /v1/organizations/providers/google/projects/{project_number}/data_controls` | `BetaGoogleManagedProjectDataControls` |

## [`client.beta().organization().users()`](src/resources/beta/organization/users.rs)

| Method                         | Endpoint                                          | Returns                      |
| ------------------------------ | ------------------------------------------------- | ---------------------------- |
| `retrieve(UserRetrieveParams)` | `GET /v1/organizations/users/{user_id}`           | `BetaOrganizationUser`       |
| `update(UserUpdateParams)`     | `POST /v1/organizations/users/{user_id}`          | `BetaOrganizationUser`       |
| `list(UserListParams)`         | `GET /v1/organizations/users`                     | `Page<BetaOrganizationUser>` |
| `remove(UserRemoveParams)`     | `DELETE /v1/organizations/users/{user_id}`        | `UserRemoveResponse`         |
| `sign_out(UserSignOutParams)`  | `POST /v1/organizations/users/{user_id}/sign_out` | `BetaOrganizationUser`       |

## [`client.beta().organization().workspaces()`](src/resources/beta/organization/workspaces/mod.rs)

| Method                              | Endpoint                                                   | Returns               |
| ----------------------------------- | ---------------------------------------------------------- | --------------------- |
| `create(WorkspaceCreateParams)`     | `POST /v1/organizations/workspaces`                        | `BetaWorkspace`       |
| `retrieve(WorkspaceRetrieveParams)` | `GET /v1/organizations/workspaces/{workspace_id}`          | `BetaWorkspace`       |
| `update(WorkspaceUpdateParams)`     | `POST /v1/organizations/workspaces/{workspace_id}`         | `BetaWorkspace`       |
| `list(WorkspaceListParams)`         | `GET /v1/organizations/workspaces`                         | `Page<BetaWorkspace>` |
| `archive(WorkspaceArchiveParams)`   | `POST /v1/organizations/workspaces/{workspace_id}/archive` | `BetaWorkspace`       |

## [`client.beta().organization().workspaces().rate_limits()`](src/resources/beta/organization/workspaces/rate_limits.rs)

| Method                          | Endpoint                                                                       | Returns                        |
| ------------------------------- | ------------------------------------------------------------------------------ | ------------------------------ |
| `update(RateLimitUpdateParams)` | `POST /v1/organizations/workspaces/{workspace_id}/rate_limits/{rate_limit_id}` | `BetaWorkspaceRateLimit`       |
| `list(RateLimitListParams)`     | `GET /v1/organizations/workspaces/{workspace_id}/rate_limits`                  | `Page<BetaWorkspaceRateLimit>` |

## [`client.beta().organization().workspaces().members()`](src/resources/beta/organization/workspaces/members.rs)

| Method                           | Endpoint                                                               | Returns                     |
| -------------------------------- | ---------------------------------------------------------------------- | --------------------------- |
| `retrieve(MemberRetrieveParams)` | `GET /v1/organizations/workspaces/{workspace_id}/members/{user_id}`    | `BetaWorkspaceMember`       |
| `update(MemberUpdateParams)`     | `POST /v1/organizations/workspaces/{workspace_id}/members/{user_id}`   | `BetaWorkspaceMember`       |
| `list(MemberListParams)`         | `GET /v1/organizations/workspaces/{workspace_id}/members`              | `Page<BetaWorkspaceMember>` |
| `add(MemberAddParams)`           | `POST /v1/organizations/workspaces/{workspace_id}/members`             | `BetaWorkspaceMember`       |
| `remove(MemberRemoveParams)`     | `DELETE /v1/organizations/workspaces/{workspace_id}/members/{user_id}` | `MemberRemoveResponse`      |

## [`client.beta().organization().workspaces().service_accounts()`](src/resources/beta/organization/workspaces/service_accounts.rs)

| Method                                   | Endpoint                                                                                   | Returns                                   |
| ---------------------------------------- | ------------------------------------------------------------------------------------------ | ----------------------------------------- |
| `retrieve(ServiceAccountRetrieveParams)` | `GET /v1/organizations/workspaces/{workspace_id}/service_accounts/{service_account_id}`    | `BetaServiceAccountWorkspaceMember`       |
| `update(ServiceAccountUpdateParams)`     | `POST /v1/organizations/workspaces/{workspace_id}/service_accounts/{service_account_id}`   | `BetaServiceAccountWorkspaceMember`       |
| `list(ServiceAccountListParams)`         | `GET /v1/organizations/workspaces/{workspace_id}/service_accounts`                         | `Page<BetaServiceAccountWorkspaceMember>` |
| `add(ServiceAccountAddParams)`           | `POST /v1/organizations/workspaces/{workspace_id}/service_accounts`                        | `BetaServiceAccountWorkspaceMember`       |
| `remove(ServiceAccountRemoveParams)`     | `DELETE /v1/organizations/workspaces/{workspace_id}/service_accounts/{service_account_id}` | `ServiceAccountRemoveResponse`            |
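
This resource and `service_accounts().workspaces()` both return `BetaServiceAccountWorkspaceMember`. A minimal sketch showing how one ID pair maps to the `DELETE` path on each side; the `Membership` type and its methods are hypothetical.

```rust
/// Hypothetical pair of a workspace ID and a service account ID.
struct Membership<'a> {
    workspace_id: &'a str,
    service_account_id: &'a str,
}

impl<'a> Membership<'a> {
    /// Path used by `workspaces().service_accounts()` for retrieve, update, and remove.
    fn workspace_side_path(&self) -> String {
        format!(
            "/v1/organizations/workspaces/{}/service_accounts/{}",
            self.workspace_id, self.service_account_id
        )
    }

    /// Path used by `service_accounts().workspaces()` for remove.
    fn service_account_side_path(&self) -> String {
        format!(
            "/v1/organizations/service_accounts/{}/workspaces/{}",
            self.service_account_id, self.workspace_id
        )
    }
}
```

Only the workspace side lists `retrieve` and `update`, and the two `remove` methods return different response types.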

## [`client.beta().organization().rate_limits()`](src/resources/beta/organization/rate_limits.rs)

| Method                      | Endpoint                            | Returns                           |
| --------------------------- | ----------------------------------- | --------------------------------- |
| `list(RateLimitListParams)` | `GET /v1/organizations/rate_limits` | `Page<BetaOrganizationRateLimit>` |

## [`client.beta().organization().compliance_settings()`](src/resources/beta/organization/compliance_settings.rs)

| Method                                      | Endpoint                                     | Returns                  |
| ------------------------------------------- | -------------------------------------------- | ------------------------ |
| `retrieve(ComplianceSettingRetrieveParams)` | `GET /v1/organizations/compliance_settings`  | `BetaComplianceSettings` |
| `update(ComplianceSettingUpdateParams)`     | `POST /v1/organizations/compliance_settings` | `BetaComplianceSettings` |

## [`client.beta().organization().ip_allowlist()`](src/resources/beta/organization/ip_allowlist.rs)

| Method                                | Endpoint                              | Returns           |
| ------------------------------------- | ------------------------------------- | ----------------- |
| `retrieve(IpAllowlistRetrieveParams)` | `GET /v1/organizations/ip_allowlist`  | `BetaIpAllowlist` |
| `update(IpAllowlistUpdateParams)`     | `POST /v1/organizations/ip_allowlist` | `BetaIpAllowlist` |

## [`client.beta().organization().analytics().summaries()`](src/resources/beta/organization/analytics/summaries.rs)

| Method                    | Endpoint                                    | Returns                                       |
| ------------------------- | ------------------------------------------- | --------------------------------------------- |
| `list(SummaryListParams)` | `GET /v1/organizations/analytics/summaries` | `Page<BetaAnalyticsSingleDayActivitySummary>` |

## [`client.beta().organization().analytics().users()`](src/resources/beta/organization/analytics/users.rs)

| Method                 | Endpoint                                | Returns                           |
| ---------------------- | --------------------------------------- | --------------------------------- |
| `list(UserListParams)` | `GET /v1/organizations/analytics/users` | `Page<BetaAnalyticsUserActivity>` |

## [`client.beta().organization().analytics().apps().chat().projects()`](src/resources/beta/organization/analytics/apps/chat/projects.rs)

| Method                    | Endpoint                                             | Returns                              |
| ------------------------- | ---------------------------------------------------- | ------------------------------------ |
| `list(ProjectListParams)` | `GET /v1/organizations/analytics/apps/chat/projects` | `Page<BetaAnalyticsProjectActivity>` |

## [`client.beta().organization().analytics().projects()`](src/resources/beta/organization/analytics/projects.rs)

| Method                    | Endpoint                                   | Returns                                     |
| ------------------------- | ------------------------------------------ | ------------------------------------------- |
| `list(ProjectListParams)` | `GET /v1/organizations/analytics/projects` | `Page<BetaAnalyticsSessionProjectActivity>` |

## [`client.beta().organization().analytics().connectors()`](src/resources/beta/organization/analytics/connectors.rs)

| Method                      | Endpoint                                     | Returns                                |
| --------------------------- | -------------------------------------------- | -------------------------------------- |
| `list(ConnectorListParams)` | `GET /v1/organizations/analytics/connectors` | `Page<BetaAnalyticsConnectorActivity>` |

## [`client.beta().organization().analytics().plugins()`](src/resources/beta/organization/analytics/plugins.rs)

| Method                   | Endpoint                                  | Returns                             |
| ------------------------ | ----------------------------------------- | ----------------------------------- |
| `list(PluginListParams)` | `GET /v1/organizations/analytics/plugins` | `Page<BetaAnalyticsPluginActivity>` |

## [`client.beta().organization().analytics().skills()`](src/resources/beta/organization/analytics/skills.rs)

| Method                  | Endpoint                                 | Returns                            |
| ----------------------- | ---------------------------------------- | ---------------------------------- |
| `list(SkillListParams)` | `GET /v1/organizations/analytics/skills` | `Page<BetaAnalyticsSkillActivity>` |

## [`client.beta().organization().analytics().artifacts()`](src/resources/beta/organization/analytics/artifacts.rs)

| Method                     | Endpoint                                    | Returns                               |
| -------------------------- | ------------------------------------------- | ------------------------------------- |
| `list(ArtifactListParams)` | `GET /v1/organizations/analytics/artifacts` | `Page<BetaAnalyticsArtifactActivity>` |

## [`client.beta().organization().analytics().usage()`](src/resources/beta/organization/analytics/usage.rs)

| Method                  | Endpoint                                | Returns                        |
| ----------------------- | --------------------------------------- | ------------------------------ |
| `list(UsageListParams)` | `GET /v1/organizations/analytics/usage` | `Page<BetaAnalyticsUsageItem>` |

## [`client.beta().organization().analytics().cost()`](src/resources/beta/organization/analytics/cost.rs)

| Method                 | Endpoint                               | Returns                       |
| ---------------------- | -------------------------------------- | ----------------------------- |
| `list(CostListParams)` | `GET /v1/organizations/analytics/cost` | `Page<BetaAnalyticsCostItem>` |

## [`client.beta().organization().analytics().usage_report()`](src/resources/beta/organization/analytics/usage_report.rs)

| Method                        | Endpoint                                       | Returns                                    |
| ----------------------------- | ---------------------------------------------- | ------------------------------------------ |
| `list(UsageReportListParams)` | `GET /v1/organizations/analytics/usage_report` | `Page<BetaAnalyticsUsageReportTimeBucket>` |

## [`client.beta().organization().analytics().user_usage_report()`](src/resources/beta/organization/analytics/user_usage_report.rs)

| Method                            | Endpoint                                            | Returns                             |
| --------------------------------- | --------------------------------------------------- | ----------------------------------- |
| `list(UserUsageReportListParams)` | `GET /v1/organizations/analytics/user_usage_report` | `Page<BetaAnalyticsUsageUsersItem>` |

## [`client.beta().organization().analytics().cost_report()`](src/resources/beta/organization/analytics/cost_report.rs)

| Method                       | Endpoint                                      | Returns                                   |
| ---------------------------- | --------------------------------------------- | ----------------------------------------- |
| `list(CostReportListParams)` | `GET /v1/organizations/analytics/cost_report` | `Page<BetaAnalyticsCostReportTimeBucket>` |

## [`client.beta().organization().analytics().user_cost_report()`](src/resources/beta/organization/analytics/user_cost_report.rs)

| Method                           | Endpoint                                           | Returns                            |
| -------------------------------- | -------------------------------------------------- | ---------------------------------- |
| `list(UserCostReportListParams)` | `GET /v1/organizations/analytics/user_cost_report` | `Page<BetaAnalyticsCostUsersItem>` |

## [`client.beta().organization().spend_limits()`](src/resources/beta/organization/spend_limits/mod.rs)

| Method                               | Endpoint                                                 | Returns                    |
| ------------------------------------ | -------------------------------------------------------- | -------------------------- |
| `retrieve(SpendLimitRetrieveParams)` | `GET /v1/organizations/spend_limits/{spend_limit_id}`    | `BetaSpendLimit`           |
| `list(SpendLimitListParams)`         | `GET /v1/organizations/spend_limits`                     | `Page<BetaSpendLimit>`     |
| `delete(SpendLimitDeleteParams)`     | `DELETE /v1/organizations/spend_limits/{spend_limit_id}` | `SpendLimitDeleteResponse` |
| `set(SpendLimitSetParams)`           | `POST /v1/organizations/spend_limits`                    | `BetaSpendLimit`           |

## [`client.beta().organization().spend_limits().effective()`](src/resources/beta/organization/spend_limits/effective.rs)

| Method                      | Endpoint                                       | Returns                  |
| --------------------------- | ---------------------------------------------- | ------------------------ |
| `list(EffectiveListParams)` | `GET /v1/organizations/spend_limits/effective` | `Page<BetaSpendSummary>` |

## [`client.beta().organization().spend_limits().increase_requests()`](src/resources/beta/organization/spend_limits/increase_requests.rs)

| Method                                    | Endpoint                                                                                         | Returns                               |
| ----------------------------------------- | ------------------------------------------------------------------------------------------------ | ------------------------------------- |
| `retrieve(IncreaseRequestRetrieveParams)` | `GET /v1/organizations/spend_limit_increase_requests/{spend_limit_increase_request_id}`          | `BetaSpendLimitIncreaseRequest`       |
| `list(IncreaseRequestListParams)`         | `GET /v1/organizations/spend_limit_increase_requests`                                            | `Page<BetaSpendLimitIncreaseRequest>` |
| `approve(IncreaseRequestApproveParams)`   | `POST /v1/organizations/spend_limit_increase_requests/{spend_limit_increase_request_id}/approve` | `IncreaseRequestApproveResponse`      |
| `deny(IncreaseRequestDenyParams)`         | `POST /v1/organizations/spend_limit_increase_requests/{spend_limit_increase_request_id}/deny`    | `BetaSpendLimitIncreaseRequest`       |
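
Although the accessor is nested under `spend_limits()`, these endpoints live at the top-level `spend_limit_increase_requests` path, and `approve` and `deny` differ only in the final segment. A minimal sketch of that mapping; the `Decision` enum and `decision_path` function are hypothetical and not part of the client.

```rust
/// Hypothetical enum for the two actions listed on an increase request.
#[derive(Clone, Copy)]
enum Decision {
    Approve,
    Deny,
}

/// Hypothetical helper: builds the `POST` path for a decision.
/// Assumption: `request_id` is already safe to use as a path segment.
fn decision_path(request_id: &str, decision: Decision) -> String {
    let action = match decision {
        Decision::Approve => "approve",
        Decision::Deny => "deny",
    };
    format!(
        "/v1/organizations/spend_limit_increase_requests/{}/{}",
        request_id, action
    )
}
```

The return types still differ: `approve` yields `IncreaseRequestApproveResponse`, while `deny` yields `BetaSpendLimitIncreaseRequest`.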

## [`client.beta().organization().rbac_groups()`](src/resources/beta/organization/rbac_groups/mod.rs)

| Method                              | Endpoint                                               | Returns                |
| ----------------------------------- | ------------------------------------------------------ | ---------------------- |
| `create(RbacGroupCreateParams)`     | `POST /v1/organizations/rbac_groups`                   | `BetaRbacGroup`        |
| `retrieve(RbacGroupRetrieveParams)` | `GET /v1/organizations/rbac_groups/{rbac_group_id}`    | `BetaRbacGroup`        |
| `update(RbacGroupUpdateParams)`     | `POST /v1/organizations/rbac_groups/{rbac_group_id}`   | `BetaRbacGroup`        |
| `list(RbacGroupListParams)`         | `GET /v1/organizations/rbac_groups`                    | `Page<BetaRbacGroup>`  |
| `delete(RbacGroupDeleteParams)`     | `DELETE /v1/organizations/rbac_groups/{rbac_group_id}` | `BetaDeletedRbacGroup` |

## [`client.beta().organization().rbac_groups().members()`](src/resources/beta/organization/rbac_groups/members.rs)

| Method                       | Endpoint                                                                 | Returns                      |
| ---------------------------- | ------------------------------------------------------------------------ | ---------------------------- |
| `list(MemberListParams)`     | `GET /v1/organizations/rbac_groups/{rbac_group_id}/members`              | `Page<BetaRbacGroupMember>`  |
| `add(MemberAddParams)`       | `POST /v1/organizations/rbac_groups/{rbac_group_id}/members`             | `BetaRbacGroupMember`        |
| `remove(MemberRemoveParams)` | `DELETE /v1/organizations/rbac_groups/{rbac_group_id}/members/{user_id}` | `BetaDeletedRbacGroupMember` |

## [`client.beta().organization().rbac_roles()`](src/resources/beta/organization/rbac_roles/mod.rs)

| Method                             | Endpoint                                          | Returns              |
| ---------------------------------- | ------------------------------------------------- | -------------------- |
| `retrieve(RbacRoleRetrieveParams)` | `GET /v1/organizations/rbac_roles/{rbac_role_id}` | `BetaRbacRole`       |
| `list(RbacRoleListParams)`         | `GET /v1/organizations/rbac_roles`                | `Page<BetaRbacRole>` |

## [`client.beta().organization().rbac_roles().permissions()`](src/resources/beta/organization/rbac_roles/permissions.rs)

| Method                       | Endpoint                                                      | Returns                        |
| ---------------------------- | ------------------------------------------------------------- | ------------------------------ |
| `list(PermissionListParams)` | `GET /v1/organizations/rbac_roles/{rbac_role_id}/permissions` | `Page<BetaRbacRolePermission>` |

## [`client.beta().organization().plugins()`](src/resources/beta/organization/plugins/mod.rs)

| Method                           | Endpoint                                       | Returns             |
| -------------------------------- | ---------------------------------------------- | ------------------- |
| `create(PluginCreateParams)`     | `POST /v1/organizations/plugins`               | `BetaPlugin`        |
| `retrieve(PluginRetrieveParams)` | `GET /v1/organizations/plugins/{plugin_id}`    | `BetaPlugin`        |
| `update(PluginUpdateParams)`     | `POST /v1/organizations/plugins/{plugin_id}`   | `BetaPlugin`        |
| `list(PluginListParams)`         | `GET /v1/organizations/plugins`                | `Page<BetaPlugin>`  |
| `delete(PluginDeleteParams)`     | `DELETE /v1/organizations/plugins/{plugin_id}` | `BetaDeletedPlugin` |

## [`client.beta().organization().plugins().versions()`](src/resources/beta/organization/plugins/versions.rs)

| Method                            | Endpoint                                                               | Returns                   |
| --------------------------------- | ---------------------------------------------------------------------- | ------------------------- |
| `create(VersionCreateParams)`     | `POST /v1/organizations/plugins/{plugin_id}/versions`                  | `BetaPluginVersion`       |
| `retrieve(VersionRetrieveParams)` | `GET /v1/organizations/plugins/{plugin_id}/versions/{version}`         | `BetaPluginVersion`       |
| `list(VersionListParams)`         | `GET /v1/organizations/plugins/{plugin_id}/versions`                   | `Page<BetaPluginVersion>` |
| `download(VersionDownloadParams)` | `GET /v1/organizations/plugins/{plugin_id}/versions/{version}/content` | `ByteStream`              |

## [`client.beta().organization().plugins().installation_settings()`](src/resources/beta/organization/plugins/installation_settings.rs)

| Method                                    | Endpoint                                                                      | Returns                                |
| ----------------------------------------- | ----------------------------------------------------------------------------- | -------------------------------------- |
| `update(InstallationSettingUpdateParams)` | `POST /v1/organizations/plugins/{plugin_id}/installation_settings/{target}`   | `BetaPluginInstallationSetting`        |
| `list(InstallationSettingListParams)`     | `GET /v1/organizations/plugins/{plugin_id}/installation_settings`             | `Page<BetaPluginInstallationSetting>`  |
| `remove(InstallationSettingRemoveParams)` | `DELETE /v1/organizations/plugins/{plugin_id}/installation_settings/{target}` | `BetaDeletedPluginInstallationSetting` |

## [`client.beta().organization().plugins().shares()`](src/resources/beta/organization/plugins/shares.rs)

| Method                  | Endpoint                                           | Returns                 |
| ----------------------- | -------------------------------------------------- | ----------------------- |
| `list(ShareListParams)` | `GET /v1/organizations/plugins/{plugin_id}/shares` | `Page<BetaPluginShare>` |

## [`client.beta().organization().plugin_marketplaces()`](src/resources/beta/organization/plugin_marketplaces.rs)

| Method                                                           | Endpoint                                                         | Returns                                 |
| ---------------------------------------------------------------- | ---------------------------------------------------------------- | --------------------------------------- |
| `retrieve(PluginMarketplaceRetrieveParams)`                      | `GET /v1/organizations/plugin_marketplaces/{marketplace_id}`     | `BetaPluginMarketplace`                 |
| `update(PluginMarketplaceUpdateParams)`                          | `POST /v1/organizations/plugin_marketplaces/{marketplace_id}`    | `BetaPluginMarketplace`                 |
| `list(PluginMarketplaceListParams)`                              | `GET /v1/organizations/plugin_marketplaces`                      | `Page<BetaPluginMarketplace>`           |
| `validate_archive(PluginMarketplaceValidateArchiveParams)`       | `POST /v1/organizations/plugin_marketplaces/validate_archive`    | `BetaPluginMarketplaceValidationReport` |
| `validate_repository(PluginMarketplaceValidateRepositoryParams)` | `POST /v1/organizations/plugin_marketplaces/validate_repository` | `BetaPluginMarketplaceValidationReport` |
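
`update` and both `validate_*` methods are `POST` requests one segment below `plugin_marketplaces`, so anything that maps requests back to methods (a mock server in tests, for example) has to try the literal segments before `{marketplace_id}`. A minimal sketch follows; `marketplace_method` and `is_id` are hypothetical names, and the path is assumed to carry no query string.

```rust
/// Hypothetical helper: true for a single, non-empty path segment.
fn is_id(segment: &str) -> bool {
    !segment.is_empty() && !segment.contains('/')
}

/// Hypothetical helper (not part of the client): names the table row that
/// matches an HTTP verb and path. Assumption: no query string in `path`.
pub fn marketplace_method(verb: &str, path: &str) -> Option<&'static str> {
    let rest = path.strip_prefix("/v1/organizations/plugin_marketplaces")?;
    match (verb, rest.strip_prefix('/')) {
        // Collection path with nothing after it.
        ("GET", None) if rest.is_empty() => Some("list"),
        // Literal segments are checked before the placeholder arms below.
        ("POST", Some("validate_archive")) => Some("validate_archive"),
        ("POST", Some("validate_repository")) => Some("validate_repository"),
        // Any other single segment is treated as `{marketplace_id}`.
        ("GET", Some(id)) if is_id(id) => Some("retrieve"),
        ("POST", Some(id)) if is_id(id) => Some("update"),
        _ => None,
    }
}
```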

## [`client.beta().organization().academy().enrollments()`](src/resources/beta/organization/academy/enrollments.rs)

| Method                       | Endpoint                                    | Returns                       |
| ---------------------------- | ------------------------------------------- | ----------------------------- |
| `list(EnrollmentListParams)` | `GET /v1/organizations/academy/enrollments` | `Page<BetaAcademyEnrollment>` |

## [`client.beta().organization().connectors()`](src/resources/beta/organization/connectors/mod.rs)

| Method                              | Endpoint                                          | Returns               |
| ----------------------------------- | ------------------------------------------------- | --------------------- |
| `retrieve(ConnectorRetrieveParams)` | `GET /v1/organizations/connectors/{connector_id}` | `BetaConnector`       |
| `list(ConnectorListParams)`         | `GET /v1/organizations/connectors`                | `Page<BetaConnector>` |

## [`client.beta().organization().connectors().rbac_roles()`](src/resources/beta/organization/connectors/rbac_roles.rs)

| Method                     | Endpoint                                                     | Returns                       |
| -------------------------- | ------------------------------------------------------------ | ----------------------------- |
| `list(RbacRoleListParams)` | `GET /v1/organizations/connectors/{connector_id}/rbac_roles` | `Page<BetaConnectorRbacRole>` |

## [`client.beta().organization().connector_requests()`](src/resources/beta/organization/connector_requests/mod.rs)

| Method                                     | Endpoint                                                                     | Returns                      |
| ------------------------------------------ | ---------------------------------------------------------------------------- | ---------------------------- |
| `retrieve(ConnectorRequestRetrieveParams)` | `GET /v1/organizations/connector_requests/{directory_connector_id}`          | `BetaConnectorRequest`       |
| `list(ConnectorRequestListParams)`         | `GET /v1/organizations/connector_requests`                                   | `Page<BetaConnectorRequest>` |
| `approve(ConnectorRequestApproveParams)`   | `POST /v1/organizations/connector_requests/{directory_connector_id}/approve` | `BetaConnectorRequest`       |
| `deny(ConnectorRequestDenyParams)`         | `POST /v1/organizations/connector_requests/{directory_connector_id}/deny`    | `BetaConnectorRequest`       |

## [`client.beta().organization().connector_requests().requesters()`](src/resources/beta/organization/connector_requests/requesters.rs)

| Method                      | Endpoint                                                                       | Returns                               |
| --------------------------- | ------------------------------------------------------------------------------ | ------------------------------------- |
| `list(RequesterListParams)` | `GET /v1/organizations/connector_requests/{directory_connector_id}/requesters` | `Page<BetaConnectorRequestRequester>` |

## [`client.beta().organization().connector_request_blocks()`](src/resources/beta/organization/connector_request_blocks.rs)

| Method                                          | Endpoint                                                                     | Returns                            |
| ----------------------------------------------- | ---------------------------------------------------------------------------- | ---------------------------------- |
| `retrieve(ConnectorRequestBlockRetrieveParams)` | `GET /v1/organizations/connector_request_blocks/{directory_connector_id}`    | `BetaConnectorRequestBlock`        |
| `list(ConnectorRequestBlockListParams)`         | `GET /v1/organizations/connector_request_blocks`                             | `Page<BetaConnectorRequestBlock>`  |
| `delete(ConnectorRequestBlockDeleteParams)`     | `DELETE /v1/organizations/connector_request_blocks/{directory_connector_id}` | `BetaDeletedConnectorRequestBlock` |
| `set(ConnectorRequestBlockSetParams)`           | `POST /v1/organizations/connector_request_blocks/{directory_connector_id}`   | `BetaConnectorRequestBlock`        |
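
`connector_requests()` and `connector_request_blocks()` both key their per-item endpoints on `{directory_connector_id}`. The sketch below lines up their non-`GET` methods for one ID. `ConnectorAction` and `connector_route` are hypothetical names for illustration, and the ID is assumed to be URL-safe.

```rust
/// Hypothetical enum: one variant per non-GET method in the two tables.
#[derive(Clone, Copy)]
pub enum ConnectorAction {
    Approve,
    Deny,
    SetBlock,
    DeleteBlock,
}

/// Hypothetical helper (not part of the client): returns the verb and path.
/// Assumption: `directory_connector_id` needs no percent-encoding.
pub fn connector_route(
    action: ConnectorAction,
    directory_connector_id: &str,
) -> (&'static str, String) {
    let request = format!("/v1/organizations/connector_requests/{directory_connector_id}");
    let block = format!("/v1/organizations/connector_request_blocks/{directory_connector_id}");
    match action {
        // `approve` and `deny` append an action segment to the request path.
        ConnectorAction::Approve => ("POST", format!("{request}/approve")),
        ConnectorAction::Deny => ("POST", format!("{request}/deny")),
        // `set` and `delete` share one path and differ only by verb.
        ConnectorAction::SetBlock => ("POST", block),
        ConnectorAction::DeleteBlock => ("DELETE", block),
    }
}
```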

## [`client.beta().organization().telemetry_destinations()`](src/resources/beta/organization/telemetry_destinations/mod.rs)

| Method                                         | Endpoint                                                              | Returns                                |
| ---------------------------------------------- | --------------------------------------------------------------------- | -------------------------------------- |
| `create(TelemetryDestinationCreateParams)`     | `POST /v1/organizations/telemetry_destinations`                       | `BetaTelemetryDestination`             |
| `retrieve(TelemetryDestinationRetrieveParams)` | `GET /v1/organizations/telemetry_destinations/{destination_id}`       | `BetaTelemetryDestination`             |
| `update(TelemetryDestinationUpdateParams)`     | `POST /v1/organizations/telemetry_destinations/{destination_id}`      | `BetaTelemetryDestination`             |
| `list(TelemetryDestinationListParams)`         | `GET /v1/organizations/telemetry_destinations`                        | `Page<BetaTelemetryDestination>`       |
| `delete(TelemetryDestinationDeleteParams)`     | `DELETE /v1/organizations/telemetry_destinations/{destination_id}`    | `BetaDeletedTelemetryDestination`      |
| `test(TelemetryDestinationTestParams)`         | `POST /v1/organizations/telemetry_destinations/{destination_id}/test` | `BetaTelemetryDestinationTestResponse` |

## [`client.beta().organization().telemetry_destinations().workspaces()`](src/resources/beta/organization/telemetry_destinations/workspaces.rs)

| Method                          | Endpoint                                                                                     | Returns                                    |
| ------------------------------- | -------------------------------------------------------------------------------------------- | ------------------------------------------ |
| `list(WorkspaceListParams)`     | `GET /v1/organizations/telemetry_destinations/{destination_id}/workspaces`                   | `Page<BetaTelemetryDestinationWorkspace>`  |
| `add(WorkspaceAddParams)`       | `POST /v1/organizations/telemetry_destinations/{destination_id}/workspaces/{workspace_id}`   | `BetaTelemetryDestinationWorkspace`        |
| `remove(WorkspaceRemoveParams)` | `DELETE /v1/organizations/telemetry_destinations/{destination_id}/workspaces/{workspace_id}` | `BetaDeletedTelemetryDestinationWorkspace` |
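
`add` and `remove` each act on a single `{workspace_id}`, so moving a destination to a chosen set of workspaces takes one request per difference. This is a minimal sketch, assuming `current` holds the workspace IDs gathered from every page of `list`; `plan_workspace_sync` is a hypothetical helper that only plans requests and sends nothing.

```rust
use std::collections::BTreeSet;

/// Hypothetical helper (not part of the client): lists the `add` (POST) and
/// `remove` (DELETE) requests that turn `current` into `desired`.
/// Assumption: IDs need no percent-encoding.
pub fn plan_workspace_sync(
    destination_id: &str,
    current: &[&str],
    desired: &[&str],
) -> Vec<(&'static str, String)> {
    // Ordered sets drop duplicates and keep the plan deterministic.
    let current: BTreeSet<&str> = current.iter().copied().collect();
    let desired: BTreeSet<&str> = desired.iter().copied().collect();
    let path = |workspace_id: &str| {
        format!("/v1/organizations/telemetry_destinations/{destination_id}/workspaces/{workspace_id}")
    };

    // Wanted but absent: add. Present but unwanted: remove.
    let adds = desired.difference(&current).map(|id| ("POST", path(*id)));
    let removes = current.difference(&desired).map(|id| ("DELETE", path(*id)));
    adds.chain(removes).collect()
}
```

Workspaces present in both sets produce no request, so an already matching destination yields an empty plan.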

## [`client.beta().organization().webhooks()`](src/resources/beta/organization/webhooks.rs)

| Method                                                            | Endpoint                                                                          | Returns                                        |
| ----------------------------------------------------------------- | --------------------------------------------------------------------------------- | ---------------------------------------------- |
| `create(WebhookCreateParams)`                                     | `POST /v1/organizations/webhooks`                                                 | `BetaNewOrganizationWebhookEndpoint`           |
| `retrieve(WebhookRetrieveParams)`                                 | `GET /v1/organizations/webhooks/{webhook_endpoint_id}`                            | `BetaOrganizationWebhookEndpoint`              |
| `update(WebhookUpdateParams)`                                     | `POST /v1/organizations/webhooks/{webhook_endpoint_id}`                           | `BetaOrganizationWebhookEndpoint`              |
| `list(WebhookListParams)`                                         | `GET /v1/organizations/webhooks`                                                  | `Page<BetaOrganizationWebhookEndpoint>`        |
| `delete(WebhookDeleteParams)`                                     | `DELETE /v1/organizations/webhooks/{webhook_endpoint_id}`                         | `BetaDeletedOrganizationWebhookEndpoint`       |
| `regenerate_signing_secret(WebhookRegenerateSigningSecretParams)` | `POST /v1/organizations/webhooks/{webhook_endpoint_id}/regenerate_signing_secret` | `BetaOrganizationWebhookEndpointSigningSecret` |

## [`client.beta().organization().apps().project_tag_keys()`](src/resources/beta/organization/apps/project_tag_keys/mod.rs)

| Method                                  | Endpoint                                                           | Returns                   |
| --------------------------------------- | ------------------------------------------------------------------ | ------------------------- |
| `retrieve(ProjectTagKeyRetrieveParams)` | `GET /v1/organizations/apps/project_tag_keys/{project_tag_key_id}` | `BetaProjectTagKey`       |
| `list(ProjectTagKeyListParams)`         | `GET /v1/organizations/apps/project_tag_keys`                      | `Page<BetaProjectTagKey>` |

## [`client.beta().organization().apps().project_tag_keys().values()`](src/resources/beta/organization/apps/project_tag_keys/values.rs)

| Method                      | Endpoint                                                                   | Returns                     |
| --------------------------- | -------------------------------------------------------------------------- | --------------------------- |
| `create(ValueCreateParams)` | `POST /v1/organizations/apps/project_tag_keys/{project_tag_key_id}/values` | `BetaProjectTagValue`       |
| `list(ValueListParams)`     | `GET /v1/organizations/apps/project_tag_keys/{project_tag_key_id}/values`  | `Page<BetaProjectTagValue>` |

## [`client.beta().organization().apps().projects().tags()`](src/resources/beta/organization/apps/projects/tags.rs)

| Method                        | Endpoint                                                        | Returns           |
| ----------------------------- | --------------------------------------------------------------- | ----------------- |
| `retrieve(TagRetrieveParams)` | `GET /v1/organizations/apps/projects/{claude_project_id}/tags`  | `BetaProjectTags` |
| `update(TagUpdateParams)`     | `POST /v1/organizations/apps/projects/{claude_project_id}/tags` | `BetaProjectTags` |

## [`client.beta().organization().claude_code().managed_settings().configuration()`](src/resources/beta/organization/claude_code/managed_settings/configuration.rs)

| Method                                  | Endpoint                                                            | Returns                                      |
| --------------------------------------- | ------------------------------------------------------------------- | -------------------------------------------- |
| `retrieve(ConfigurationRetrieveParams)` | `GET /v1/organizations/claude_code/managed_settings/configuration`  | `BetaClaudeCodeManagedSettingsConfiguration` |
| `update(ConfigurationUpdateParams)`     | `POST /v1/organizations/claude_code/managed_settings/configuration` | `BetaClaudeCodeManagedSettingsConfiguration` |

## [`client.beta().organization().claude_code().managed_settings().rbac_groups()`](src/resources/beta/organization/claude_code/managed_settings/rbac_groups.rs)

| Method                              | Endpoint                                                                            | Returns                                               |
| ----------------------------------- | ----------------------------------------------------------------------------------- | ----------------------------------------------------- |
| `retrieve(RbacGroupRetrieveParams)` | `GET /v1/organizations/claude_code/managed_settings/rbac_groups/{rbac_group_id}`    | `BetaClaudeCodeRbacGroupManagedSettings`              |
| `list(RbacGroupListParams)`         | `GET /v1/organizations/claude_code/managed_settings/rbac_groups`                    | `Page<BetaClaudeCodeRbacGroupManagedSettingsSummary>` |
| `delete(RbacGroupDeleteParams)`     | `DELETE /v1/organizations/claude_code/managed_settings/rbac_groups/{rbac_group_id}` | `BetaDeletedClaudeCodeRbacGroupManagedSettings`       |
| `set(RbacGroupSetParams)`           | `POST /v1/organizations/claude_code/managed_settings/rbac_groups/{rbac_group_id}`   | `BetaClaudeCodeRbacGroupManagedSettings`              |

## [`client.beta().organization().claude_code().managed_settings().rbac_group_default()`](src/resources/beta/organization/claude_code/managed_settings/rbac_group_default.rs)

| Method                                     | Endpoint                                                                 | Returns                                         |
| ------------------------------------------ | ------------------------------------------------------------------------ | ----------------------------------------------- |
| `retrieve(RbacGroupDefaultRetrieveParams)` | `GET /v1/organizations/claude_code/managed_settings/rbac_group_default`  | `BetaClaudeCodeRbacGroupDefaultManagedSettings` |
| `update(RbacGroupDefaultUpdateParams)`     | `POST /v1/organizations/claude_code/managed_settings/rbac_group_default` | `BetaClaudeCodeRbacGroupDefaultManagedSettings` |
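
The three `managed_settings()` resources share a path prefix but not a method set: the `POST` is named `set` for `rbac_groups()` and `update` for the other two, and only `rbac_groups()` lists a `delete`. The sketch below records those differences; `Scope` and its methods are hypothetical, and the group ID is assumed to be URL-safe.

```rust
const BASE: &str = "/v1/organizations/claude_code/managed_settings";

/// Hypothetical enum (not part of the client): one variant per resource.
pub enum Scope<'a> {
    Configuration,
    /// Holds the `{rbac_group_id}`; assumed to need no percent-encoding.
    RbacGroup(&'a str),
    RbacGroupDefault,
}

impl Scope<'_> {
    /// Path used by both `retrieve` (GET) and the write method (POST).
    pub fn path(&self) -> String {
        match self {
            Scope::Configuration => format!("{}/configuration", BASE),
            Scope::RbacGroup(id) => format!("{}/rbac_groups/{}", BASE, id),
            Scope::RbacGroupDefault => format!("{}/rbac_group_default", BASE),
        }
    }

    /// Name of the client method that issues the POST for this scope.
    pub fn write_method(&self) -> &'static str {
        match self {
            Scope::RbacGroup(_) => "set",
            Scope::Configuration | Scope::RbacGroupDefault => "update",
        }
    }

    /// Whether the resource's table lists a `delete` method.
    pub fn has_delete(&self) -> bool {
        matches!(self, Scope::RbacGroup(_))
    }
}
```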

## [`client.beta().organization().claude_tag().slack_channels()`](src/resources/beta/organization/claude_tag/slack_channels.rs)

| Method                                 | Endpoint                                                  | Returns                            |
| -------------------------------------- | --------------------------------------------------------- | ---------------------------------- |
| `create(SlackChannelCreateParams)`     | `POST /v1/organizations/claude_tag/slack_channels`        | `BetaClaudeTagSlackChannel`        |
| `retrieve(SlackChannelRetrieveParams)` | `GET /v1/organizations/claude_tag/slack_channels/{id}`    | `BetaClaudeTagSlackChannel`        |
| `update(SlackChannelUpdateParams)`     | `POST /v1/organizations/claude_tag/slack_channels/{id}`   | `BetaClaudeTagSlackChannel`        |
| `list(SlackChannelListParams)`         | `GET /v1/organizations/claude_tag/slack_channels`         | `Page<BetaClaudeTagSlackChannel>`  |
| `delete(SlackChannelDeleteParams)`     | `DELETE /v1/organizations/claude_tag/slack_channels/{id}` | `BetaClaudeTagDeletedSlackChannel` |

## [`client.beta().organization().claude_tag().slack_workspaces()`](src/resources/beta/organization/claude_tag/slack_workspaces.rs)

| Method                                   | Endpoint                                                  | Returns                             |
| ---------------------------------------- | --------------------------------------------------------- | ----------------------------------- |
| `retrieve(SlackWorkspaceRetrieveParams)` | `GET /v1/organizations/claude_tag/slack_workspaces/{id}`  | `BetaClaudeTagSlackWorkspace`       |
| `update(SlackWorkspaceUpdateParams)`     | `POST /v1/organizations/claude_tag/slack_workspaces/{id}` | `BetaClaudeTagSlackWorkspace`       |
| `list(SlackWorkspaceListParams)`         | `GET /v1/organizations/claude_tag/slack_workspaces`       | `Page<BetaClaudeTagSlackWorkspace>` |

## [`client.beta().organization().claude_tag().bundles()`](src/resources/beta/organization/claude_tag/bundles/mod.rs)

| Method                           | Endpoint                                                | Returns                     |
| -------------------------------- | ------------------------------------------------------- | --------------------------- |
| `create(BundleCreateParams)`     | `POST /v1/organizations/claude_tag/bundles`             | `BetaClaudeTagBundle`       |
| `retrieve(BundleRetrieveParams)` | `GET /v1/organizations/claude_tag/bundles/{bundle_id}`  | `BetaClaudeTagBundle`       |
| `update(BundleUpdateParams)`     | `POST /v1/organizations/claude_tag/bundles/{bundle_id}` | `BetaClaudeTagBundle`       |
| `list(BundleListParams)`         | `GET /v1/organizations/claude_tag/bundles`              | `Page<BetaClaudeTagBundle>` |

## [`client.beta().organization().claude_tag().bundles().plugins()`](src/resources/beta/organization/claude_tag/bundles/plugins.rs)

| Method                           | Endpoint                                                        | Returns                      |
| -------------------------------- | --------------------------------------------------------------- | ---------------------------- |
| `retrieve(PluginRetrieveParams)` | `GET /v1/organizations/claude_tag/bundles/{bundle_id}/plugins`  | `BetaClaudeTagBundlePlugins` |
| `update(PluginUpdateParams)`     | `POST /v1/organizations/claude_tag/bundles/{bundle_id}/plugins` | `BetaClaudeTagBundlePlugins` |

## [`client.beta().organization().claude_tag().bundles().repositories()`](src/resources/beta/organization/claude_tag/bundles/repositories.rs)

| Method                               | Endpoint                                                             | Returns                           |
| ------------------------------------ | -------------------------------------------------------------------- | --------------------------------- |
| `retrieve(RepositoryRetrieveParams)` | `GET /v1/organizations/claude_tag/bundles/{bundle_id}/repositories`  | `BetaClaudeTagBundleRepositories` |
| `update(RepositoryUpdateParams)`     | `POST /v1/organizations/claude_tag/bundles/{bundle_id}/repositories` | `BetaClaudeTagBundleRepositories` |

## [`client.beta().organization().claude_tag().bundles().credentials()`](src/resources/beta/organization/claude_tag/bundles/credentials.rs)

| Method                               | Endpoint                                                                              | Returns                                |
| ------------------------------------ | ------------------------------------------------------------------------------------- | -------------------------------------- |
| `create(CredentialCreateParams)`     | `POST /v1/organizations/claude_tag/bundles/{bundle_id}/credentials`                   | `BetaClaudeTagBundleCredential`        |
| `retrieve(CredentialRetrieveParams)` | `GET /v1/organizations/claude_tag/bundles/{bundle_id}/credentials/{credential_id}`    | `BetaClaudeTagBundleCredential`        |
| `update(CredentialUpdateParams)`     | `POST /v1/organizations/claude_tag/bundles/{bundle_id}/credentials/{credential_id}`   | `BetaClaudeTagBundleCredential`        |
| `list(CredentialListParams)`         | `GET /v1/organizations/claude_tag/bundles/{bundle_id}/credentials`                    | `Page<BetaClaudeTagBundleCredential>`  |
| `delete(CredentialDeleteParams)`     | `DELETE /v1/organizations/claude_tag/bundles/{bundle_id}/credentials/{credential_id}` | `BetaClaudeTagDeletedBundleCredential` |

## [`client.beta().organization().claude_tag().bundles().domains()`](src/resources/beta/organization/claude_tag/bundles/domains.rs)

| Method                           | Endpoint                                                                      | Returns                            |
| -------------------------------- | ----------------------------------------------------------------------------- | ---------------------------------- |
| `create(DomainCreateParams)`     | `POST /v1/organizations/claude_tag/bundles/{bundle_id}/domains`               | `BetaClaudeTagBundleDomain`        |
| `retrieve(DomainRetrieveParams)` | `GET /v1/organizations/claude_tag/bundles/{bundle_id}/domains/{domain_id}`    | `BetaClaudeTagBundleDomain`        |
| `update(DomainUpdateParams)`     | `POST /v1/organizations/claude_tag/bundles/{bundle_id}/domains/{domain_id}`   | `BetaClaudeTagBundleDomain`        |
| `list(DomainListParams)`         | `GET /v1/organizations/claude_tag/bundles/{bundle_id}/domains`                | `Page<BetaClaudeTagBundleDomain>`  |
| `delete(DomainDeleteParams)`     | `DELETE /v1/organizations/claude_tag/bundles/{bundle_id}/domains/{domain_id}` | `BetaClaudeTagDeletedBundleDomain` |

## [`client.beta().organization().claude_tag().bundles().targets()`](src/resources/beta/organization/claude_tag/bundles/targets.rs)

| Method                           | Endpoint                                                                      | Returns                            |
| -------------------------------- | ----------------------------------------------------------------------------- | ---------------------------------- |
| `create(TargetCreateParams)`     | `POST /v1/organizations/claude_tag/bundles/{bundle_id}/targets`               | `BetaClaudeTagBundleTarget`        |
| `retrieve(TargetRetrieveParams)` | `GET /v1/organizations/claude_tag/bundles/{bundle_id}/targets/{target_id}`    | `BetaClaudeTagBundleTarget`        |
| `list(TargetListParams)`         | `GET /v1/organizations/claude_tag/bundles/{bundle_id}/targets`                | `Page<BetaClaudeTagBundleTarget>`  |
| `delete(TargetDeleteParams)`     | `DELETE /v1/organizations/claude_tag/bundles/{bundle_id}/targets/{target_id}` | `BetaClaudeTagDeletedBundleTarget` |
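
The resources nested under `bundles()` come in two shapes. `plugins()` and `repositories()` expose only `retrieve` and `update` on one path with no item ID, while `credentials()`, `domains()`, and `targets()` are collections with per-item paths, and `targets()` lists no `update`. A minimal sketch of that layout follows; `Child`, `Op`, and `bundle_route` are hypothetical names, and IDs are assumed to be URL-safe.

```rust
/// Hypothetical enum: the resources nested under a bundle.
#[derive(Clone, Copy)]
pub enum Child {
    Plugins,
    Repositories,
    Credentials,
    Domains,
    Targets,
}

/// Hypothetical enum: the method names used in the bundle tables.
#[derive(Clone, Copy)]
pub enum Op {
    Create,
    Retrieve,
    Update,
    List,
    Delete,
}

/// Hypothetical helper (not part of the client): returns the verb and path,
/// or `None` when no table row matches the combination.
/// Assumption: IDs need no percent-encoding.
pub fn bundle_route(
    bundle_id: &str,
    child: Child,
    op: Op,
    item_id: Option<&str>,
) -> Option<(&'static str, String)> {
    let segment = match child {
        Child::Plugins => "plugins",
        Child::Repositories => "repositories",
        Child::Credentials => "credentials",
        Child::Domains => "domains",
        Child::Targets => "targets",
    };
    let base = format!("/v1/organizations/claude_tag/bundles/{bundle_id}/{segment}");
    let single_path = matches!(child, Child::Plugins | Child::Repositories);

    match (single_path, op, item_id) {
        // plugins and repositories: one path, no item ID.
        (true, Op::Retrieve, None) => Some(("GET", base)),
        (true, Op::Update, None) => Some(("POST", base)),
        // Collection-level methods.
        (false, Op::Create, None) => Some(("POST", base)),
        (false, Op::List, None) => Some(("GET", base)),
        // Item-level methods; targets has no update row.
        (false, Op::Retrieve, Some(id)) => Some(("GET", format!("{base}/{id}"))),
        (false, Op::Update, Some(id)) if !matches!(child, Child::Targets) => {
            Some(("POST", format!("{base}/{id}")))
        }
        (false, Op::Delete, Some(id)) => Some(("DELETE", format!("{base}/{id}"))),
        _ => None,
    }
}
```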
